# Build an MCP client
Source: https://modelcontextprotocol.io/docs/2026-07-28/develop/build-client

Get started building your own client that can integrate with all MCP servers.

In this tutorial, you'll learn how to build an LLM-powered chatbot client that connects to MCP servers.

Before you begin, it helps to complete our [Build an MCP Server](/docs/2026-07-28/develop/build-server) tutorial so you understand how clients and servers communicate.

> [tab] Python
>
> [You can find the complete code for this tutorial here.](https://github.com/modelcontextprotocol/quickstart-resources/tree/main/mcp-client-python)
>
> ## System Requirements
>
> Before starting, ensure your system meets these requirements:
>
> * macOS, Windows, or Linux computer
> * Python 3.11 or higher installed
> * Latest version of `uv` installed
> * [Python MCP SDK](https://github.com/modelcontextprotocol/python-sdk) 2.4.0 or higher (see the [SDK documentation](https://py.sdk.modelcontextprotocol.io/))
>
> ## Setting Up Your Environment
>
> First, create a new Python project with `uv`:
>
> ```bash macOS/Linux theme={null}
> # Create project directory
> uv init mcp-client
> cd mcp-client
>
> # Create virtual environment
> uv venv
>
> # Activate virtual environment
> source .venv/bin/activate
>
> # Install required packages
> uv add mcp anthropic python-dotenv
>
> # Create our main file
> touch client.py
> ```
>
> ```powershell Windows theme={null}
> # Create project directory
> uv init mcp-client
> cd mcp-client
>
> # Create virtual environment
> uv venv
>
> # Activate virtual environment
> .venv\Scripts\activate
>
> # Install required packages
> uv add mcp anthropic python-dotenv
>
> # Create our main file
> new-item client.py
> ```
>
> ## Setting Up Your API Key
>
> You'll need an Anthropic API key from the [Claude Console](https://platform.claude.com/keys/api-keys).
>
> Create a `.env` file to store it:
>
> ```bash theme={null}
> echo "ANTHROPIC_API_KEY=your-api-key-goes-here" > .env
> ```
>
> Add `.env` to your `.gitignore`:
>
> ```bash theme={null}
> echo ".env" >> .gitignore
> ```
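>
> The `echo` commands above assume a Unix-style shell. In Windows PowerShell 5.1, `>` writes UTF-16, while `python-dotenv` reads UTF-8 by default. As a portable alternative, here is a minimal sketch that writes both files from Python. The `write_env_files` helper is hypothetical and not part of the tutorial's code.
>
> ```python theme={null}
> from pathlib import Path
>
>
> def write_env_files(project_dir: Path, api_key: str) -> None:
>     """Hypothetical helper: write .env as UTF-8 and list it in .gitignore."""
>     (project_dir / ".env").write_text(f"ANTHROPIC_API_KEY={api_key}\n", encoding="utf-8")
>
>     gitignore = project_dir / ".gitignore"
>     lines = gitignore.read_text(encoding="utf-8").splitlines() if gitignore.exists() else []
>     # Add the entry only once, keeping any existing lines.
>     if ".env" not in lines:
>         gitignore.write_text("\n".join([*lines, ".env"]) + "\n", encoding="utf-8")
> ```
>
> For example, call `write_env_files(Path("."), "your-api-key-goes-here")` from the project directory. It overwrites any existing `.env`.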
>
> > [!WARNING]
> >
> > Keep your `ANTHROPIC_API_KEY` secret! Never commit it to version control or share it.
>
> ## Creating the Client
>
> ### Imports and Setup
>
> First, let's set up our imports and constants in `client.py`:
>
> ```python theme={null}
> import asyncio
> import json
> import os
> import signal
> import sys
> from contextlib import AsyncExitStack
>
> from anthropic import Anthropic
> from dotenv import load_dotenv
> from mcp import Client, MCPError, StdioServerParameters
> from mcp_types import CallToolResult, EmbeddedResource, ImageContent, Implementation, TextContent, TextResourceContents
>
> load_dotenv()  # load environment variables from .env
>
> ANTHROPIC_MODEL = "claude-haiku-5-5"
> # The model thinks adaptively unless told otherwise, and max_tokens caps thinking
> # plus the reply, so leave room for both.
> MAX_TOKENS = 10000
> MAX_TOOL_TURNS = 10
> SYSTEM_PROMPT = "You are a helpful assistant. Use the available tools when they help answer the question."
> # Image types the Messages API accepts.
> SUPPORTED_IMAGE_TYPES = {"image/jpeg", "image/png", "image/gif", "image/webp"}
> ```
>
> `mcp_types` holds the protocol's types. It is installed along with `mcp`.
>
> ### Basic Client Structure
>
> Next, let's create the class that holds the connection and the conversation:
>
> ```python theme={null}
> class MCPClient:
>     def __init__(self):
>         # Initialize session and client objects
>         self.client: Client | None = None
>         self.exit_stack = AsyncExitStack()
>         self._anthropic: Anthropic | None = None
>         self.tools: list[dict] = []
>         self.messages: list[dict] = []
>
>     @property
>     def anthropic(self) -> Anthropic:
>         """Lazy-initialize Anthropic client when needed"""
>         if self._anthropic is None:
>             self._anthropic = Anthropic(api_key=os.getenv("ANTHROPIC_API_KEY"))
>         return self._anthropic
> ```
>
> Your program talks to the server through a single object, `Client`, which has methods for listing tools and calling them. `messages` holds the conversation, so Claude can answer follow-up questions.
>
> The methods in the following sections go inside the `MCPClient` class, so indent them one level when you add them.
>
> ### Server Connection Management
>
> Next, we'll add the method that connects to a server:
>
> ```python theme={null}
> async def connect_to_server(self, server_command: list[str]):
>     """Connect to an MCP server
>
>     Args:
>         server_command: The command that starts the server, and its arguments
>     """
>     server_params = StdioServerParameters(command=server_command[0], args=server_command[1:])
>
>     # Client launches the command itself when given StdioServerParameters.
>     # "auto", the SDK's default, probes server/discover, falling back to the
>     # 2025-11-25 handshake.
>     self.client = await self.exit_stack.enter_async_context(
>         Client(
>             server_params,
>             mode="auto",
>             client_info=Implementation(name="mcp-client-python", version="1.0.0"),
>         )
>     )
>
>     # The tools are listed once, here; this client doesn't follow later changes.
>     response = await self.client.list_tools()
>     self.tools = [
>         {"name": tool.name, "description": tool.description, "input_schema": tool.input_schema}
>         for tool in response.tools
>     ]
>     print(
>         f"\nConnected over protocol {self.client.protocol_version} with tools:",
>         [tool.name for tool in response.tools],
>     )
> ```
>
> `StdioServerParameters` describes the command that starts the server. Given one, `Client` launches the server as a subprocess, talks to it over stdio, and negotiates a protocol version with it. The `AsyncExitStack` keeps the connection open after this method returns, until `cleanup` closes it.
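>
> To see that lifetime in isolation, here is a minimal standard-library sketch. `fake_connection` and `Holder` are hypothetical stand-ins for `Client` and `MCPClient`.
>
> ```python theme={null}
> import asyncio
> from contextlib import AsyncExitStack, asynccontextmanager
>
> events: list[str] = []
>
>
> @asynccontextmanager
> async def fake_connection():
>     """Hypothetical stand-in for Client: records when it opens and closes."""
>     events.append("open")
>     try:
>         yield "connection"
>     finally:
>         events.append("close")
>
>
> class Holder:
>     """Hypothetical stand-in for MCPClient."""
>
>     def __init__(self):
>         self.exit_stack = AsyncExitStack()
>         self.connection: str | None = None
>
>     async def connect(self):
>         # The stack takes over the exit step, so returning here doesn't close it.
>         self.connection = await self.exit_stack.enter_async_context(fake_connection())
>
>     async def cleanup(self):
>         await self.exit_stack.aclose()
>
>
> async def demo():
>     holder = Holder()
>     await holder.connect()
>     events.append("use")
>     await holder.cleanup()
>
>
> asyncio.run(demo())
> print(events)  # ['open', 'use', 'close']
> ```
>
> A plain `async with` block inside `connect` would close the connection before the method returned, so `use` would come after `close`.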
>
> ### Converting Tool Results
>
> MCP and the Messages API use different content blocks, so a tool result has to be converted before it goes to Claude. Add this function above the `MCPClient` class:
>
> ```python theme={null}
> def tool_result_content(result: CallToolResult) -> list[dict]:
>     """Translate an MCP tool result into content for an Anthropic tool_result.
>
>     MCP and Anthropic content blocks differ, so each kind is converted. A kind
>     the model cannot take becomes a placeholder rather than vanishing, so the
>     model knows something was there.
>     """
>     content: list[dict] = []
>     for block in result.content:
>         if isinstance(block, TextContent):
>             content.append({"type": "text", "text": block.text})
>         elif isinstance(block, ImageContent) and block.mime_type in SUPPORTED_IMAGE_TYPES:
>             content.append(
>                 {
>                     "type": "image",
>                     "source": {"type": "base64", "media_type": block.mime_type, "data": block.data},
>                 }
>             )
>         elif isinstance(block, EmbeddedResource) and isinstance(block.resource, TextResourceContents):
>             content.append({"type": "text", "text": block.resource.text})
>         else:
>             content.append({"type": "text", "text": f"[unsupported result type: {block.type}]"})
>
>     content = [block for block in content if block.get("text") != ""]
>     has_text = any(isinstance(block, TextContent) and block.text for block in result.content)
>     if result.structured_content is not None and not has_text:
>         content.append({"type": "text", "text": json.dumps(result.structured_content)})
>
>     return content
> ```
>
> Text and supported images are passed on, and a text resource becomes its text. Anything else, such as audio, becomes a placeholder. Empty text is dropped, because the Messages API rejects empty text blocks. If a result has structured content but no text, Claude gets the structured content as JSON.
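>
> You can try these rules without a server. This sketch applies them to plain dictionaries, assuming the camelCase field names `mimeType` and `structuredContent` in place of the SDK's types. The `convert` function and the sample results are hypothetical.
>
> ```python theme={null}
> import json
>
> SUPPORTED_IMAGE_TYPES = {"image/jpeg", "image/png", "image/gif", "image/webp"}
>
>
> def convert(result: dict) -> list[dict]:
>     """Hypothetical dict-based version of tool_result_content (field names assumed)."""
>     content: list[dict] = []
>     for block in result["content"]:
>         if block["type"] == "text":
>             content.append({"type": "text", "text": block["text"]})
>         elif block["type"] == "image" and block["mimeType"] in SUPPORTED_IMAGE_TYPES:
>             source = {"type": "base64", "media_type": block["mimeType"], "data": block["data"]}
>             content.append({"type": "image", "source": source})
>         elif block["type"] == "resource" and "text" in block["resource"]:
>             content.append({"type": "text", "text": block["resource"]["text"]})
>         else:
>             content.append({"type": "text", "text": f"[unsupported result type: {block['type']}]"})
>
>     # Drop empty text, then fall back to the structured content if no text was sent.
>     content = [block for block in content if block.get("text") != ""]
>     has_text = any(block["type"] == "text" and block["text"] for block in result["content"])
>     if result.get("structuredContent") is not None and not has_text:
>         content.append({"type": "text", "text": json.dumps(result["structuredContent"])})
>     return content
>
>
> # Hypothetical sample results
> audio = {"content": [{"type": "audio", "mimeType": "audio/wav", "data": "AAAA"}]}
> structured = {"content": [{"type": "text", "text": ""}], "structuredContent": {"temperature": 21}}
>
> print(convert(audio))  # [{'type': 'text', 'text': '[unsupported result type: audio]'}]
> print(convert(structured))  # [{'type': 'text', 'text': '{"temperature": 21}'}]
> ```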
>
> ### Query Processing Logic
>
> Now let's add the core functionality for processing queries and handling tool calls:
>
> ```python theme={null}
> async def process_query(self, query: str) -> str:
>     """Process a query using Claude and available tools"""
>     history_length = len(self.messages)
>     self.messages.append({"role": "user", "content": query})
>
>     final_text = []
>
>     for turn in range(MAX_TOOL_TURNS + 1):
>         response = self.anthropic.messages.create(
>             model=ANTHROPIC_MODEL,
>             max_tokens=MAX_TOKENS,
>             system=SYSTEM_PROMPT,
>             messages=self.messages,
>             tools=self.tools,
>         )
>
>         if response.stop_reason == "refusal":
>             # Drop the refused query so a follow-up doesn't send it again.
>             del self.messages[history_length:]
>             final_text.append("[The model declined to answer; the query is not kept in history]")
>             break
>
>         final_text.extend(content.text for content in response.content if content.type == "text")
>
>         if response.stop_reason == "max_tokens":
>             final_text.append("[Reply cut off at the max_tokens limit]")
>             break
>         if response.stop_reason != "tool_use":
>             # The API rejects an empty assistant message, so an empty reply isn't kept.
>             if response.content:
>                 self.messages.append({"role": "assistant", "content": response.content})
>             break
>         if turn == MAX_TOOL_TURNS:
>             final_text.append(f"[Stopped after {MAX_TOOL_TURNS} tool-use turns]")
>             break
>
>         tool_results = []
>         for tool_use in (content for content in response.content if content.type == "tool_use"):
>             final_text.append(f"[Calling tool {tool_use.name} with args {tool_use.input}]")
>             try:
>                 # call_tool validates the result against the declared schema.
>                 result = await self.client.call_tool(tool_use.name, tool_use.input)
>             except MCPError as error:
>                 # A rejected call is the model's mistake to correct, so it goes
>                 # back as a failed tool_result rather than ending the query.
>                 # Every tool_use still needs a matching result.
>                 final_text.append(f"[{tool_use.name} failed: {error}]")
>                 tool_results.append(
>                     {
>                         "type": "tool_result",
>                         "tool_use_id": tool_use.id,
>                         "content": f"Tool call {tool_use.name} failed: {error}",
>                         "is_error": True,
>                     }
>                 )
>                 continue
>
>             # structured_content is data the application can use directly.
>             if isinstance(result.structured_content, list):
>                 final_text.append(f"[{tool_use.name} returned {len(result.structured_content)} items]")
>
>             tool_results.append(
>                 {
>                     "type": "tool_result",
>                     "tool_use_id": tool_use.id,
>                     "content": tool_result_content(result),
>                     "is_error": bool(result.is_error),
>                 }
>             )
>
>         self.messages.append({"role": "assistant", "content": response.content})
>         self.messages.append({"role": "user", "content": tool_results})
>
>     return "\n".join(final_text)
> ```
>
> The method sends the conversation to Claude and loops while Claude asks for tools. Each turn replays the assistant message exactly as Claude returned it, thinking blocks included, and answers all of its `tool_use` blocks in a single user message. The Messages API rejects a conversation whose `tool_use` blocks and `tool_result` blocks don't match up by ID.
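>
> As a rough illustration of that pairing, this sketch compares the IDs in an assistant message with those in the user message that follows it. The `mismatched_ids` helper, the tool name and the IDs are hypothetical, and the API's own validation may check more than this.
>
> ```python theme={null}
> def mismatched_ids(assistant: dict, user: dict) -> list[str]:
>     """Hypothetical helper: IDs that appear on only one side of the exchange."""
>     requested = {block["id"] for block in assistant["content"] if block["type"] == "tool_use"}
>     answered = {block["tool_use_id"] for block in user["content"] if block["type"] == "tool_result"}
>     return sorted(requested ^ answered)
>
>
> # Hypothetical turn in which Claude asks for two tool calls
> assistant = {
>     "role": "assistant",
>     "content": [
>         {"type": "tool_use", "id": "t1", "name": "lookup", "input": {"key": "a"}},
>         {"type": "tool_use", "id": "t2", "name": "lookup", "input": {"key": "b"}},
>     ],
> }
> # Only the first call is answered, so the exchange is incomplete.
> user = {"role": "user", "content": [{"type": "tool_result", "tool_use_id": "t1", "content": "1"}]}
>
> print(mismatched_ids(assistant, user))  # ['t2']
> ```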
>
> `stop_reason` says why Claude stopped, and the client handles each case:
>
> * `tool_use`: Claude wants to call tools. The client runs them and continues the loop, for up to `MAX_TOOL_TURNS` rounds.
> * `max_tokens`: the reply was cut off. The client shows the partial reply, says that it is incomplete, and doesn't keep it in the conversation.
> * `refusal`: Claude declined to answer. The client says so, and removes the query from the conversation.
> * Anything else, usually `end_turn`: the client treats the reply as complete.
>
> Without these checks, a refused or cut-off reply could look like an empty answer.
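>
> Stripped of the API calls, the branching reduces to a small decision function. This sketch checks the cases in the same order as `process_query`; the `next_step` name and its return labels are hypothetical.
>
> ```python theme={null}
> MAX_TOOL_TURNS = 10
>
>
> def next_step(stop_reason: str, turn: int) -> str:
>     """Hypothetical summary of how process_query reacts to each stop_reason."""
>     if stop_reason == "refusal":
>         return "drop query"
>     if stop_reason == "max_tokens":
>         return "report cut-off"
>     if stop_reason != "tool_use":
>         return "finish"
>     # Claude wants tools: run them unless the cap has been reached.
>     return "stop at cap" if turn == MAX_TOOL_TURNS else "run tools"
>
>
> print(next_step("tool_use", 0))  # run tools
> print(next_step("tool_use", 10))  # stop at cap
> print(next_step("end_turn", 3))  # finish
> ```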
>
> A tool call can fail in two ways. If the tool itself fails, `call_tool` returns a result with `is_error` set. If the call doesn't go through, for example because the server rejects it or the connection closes, `call_tool` raises an `MCPError`. Both go back to Claude as a failed tool result, so it can correct itself and try again. If a result doesn't match the tool's output schema, `call_tool` raises a different error, which ends the query and is shown to the user.
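>
> The sketch below shows both failures ending up as the same kind of block. `FakeMCPError`, `FakeResult` and `fake_call_tool` are hypothetical stand-ins for the SDK's `MCPError`, `CallToolResult` and `call_tool`.
>
> ```python theme={null}
> import asyncio
> from dataclasses import dataclass
>
>
> class FakeMCPError(Exception):
>     """Hypothetical stand-in for MCPError."""
>
>
> @dataclass
> class FakeResult:
>     """Hypothetical stand-in for CallToolResult."""
>
>     text: str
>     is_error: bool = False
>
>
> async def fake_call_tool(name: str) -> FakeResult:
>     if name == "failing":
>         return FakeResult("the tool ran and failed", is_error=True)
>     if name == "rejected":
>         raise FakeMCPError("the call didn't go through")
>     return FakeResult("ok")
>
>
> async def run_tool(tool_use_id: str, name: str) -> dict:
>     try:
>         result = await fake_call_tool(name)
>         text, is_error = result.text, result.is_error
>     except FakeMCPError as error:
>         # Only this error type is caught; anything else ends the query.
>         text, is_error = f"Tool call {name} failed: {error}", True
>     return {"type": "tool_result", "tool_use_id": tool_use_id, "content": text, "is_error": is_error}
>
>
> for name in ("working", "failing", "rejected"):
>     print(name, asyncio.run(run_tool("t1", name))["is_error"])
> # working False
> # failing True
> # rejected True
> ```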
>
> ### Interactive Chat Interface
>
> Now we'll add the chat loop and cleanup functionality:
>
> ```python theme={null}
> async def chat_loop(self):
>     """Run an interactive chat loop"""
>     print("\nMCP Client Started!")
>     print("Type your queries, 'clear' to forget the conversation, or 'quit' to exit.")
>
>     while True:
>         # input() blocks, so keep it off the event loop.
>         try:
>             query = (await asyncio.to_thread(input, "\nQuery: ")).strip()
>         except EOFError:
>             break
>
>         if query.lower() == "quit":
>             break
>         if not query:
>             continue
>         if query.lower() == "clear":
>             self.messages.clear()
>             print("\nConversation cleared.")
>             continue
>
>         history_length = len(self.messages)
>         try:
>             response = await self.process_query(query)
>             print("\n" + response)
>         except Exception as e:
>             # Drop the failed query so a follow-up doesn't send it again.
>             del self.messages[history_length:]
>             print(f"\nError: {str(e)}")
> ```
>
> ```python theme={null}
> async def cleanup(self):
>     """Clean up resources"""
>     await self.exit_stack.aclose()
> ```
>
> `input()` blocks, so it runs on a worker thread. That keeps the event loop free to service the connection while you type.
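>
> A minimal sketch of the difference, using `time.sleep` in place of `input()` and a hypothetical heartbeat task in place of the connection's background work:
>
> ```python theme={null}
> import asyncio
> import time
>
>
> async def count_ticks(use_thread: bool) -> int:
>     """Count how often a background task runs during a blocking call."""
>     ticks = 0
>
>     async def heartbeat():  # hypothetical stand-in for servicing the connection
>         nonlocal ticks
>         while True:
>             await asyncio.sleep(0.01)
>             ticks += 1
>
>     task = asyncio.create_task(heartbeat())
>     if use_thread:
>         await asyncio.to_thread(time.sleep, 0.2)  # the loop keeps running
>     else:
>         time.sleep(0.2)  # the loop is stuck until this returns
>     task.cancel()
>     return ticks
>
>
> print(asyncio.run(count_ticks(use_thread=False)))  # 0
> print(asyncio.run(count_ticks(use_thread=True)) > 0)  # True
> ```
>
> The same reasoning applies to `messages.create` on the synchronous `Anthropic` client, which blocks the event loop while a request is in flight.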
>
> ### Main Entry Point
>
> Finally, we'll add the main execution logic, outside the class:
>
> ```python theme={null}
> async def main():
>     if len(sys.argv) < 2:
>         print("Usage: uv run client.py <server_command> [args...]", file=sys.stderr)
>         sys.exit(1)
>
>     client = MCPClient()
>     try:
>         await client.connect_to_server(sys.argv[1:])
>
>         # Check if we have a valid API key to continue
>         api_key = os.getenv("ANTHROPIC_API_KEY")
>         if not api_key:
>             print("\nNo ANTHROPIC_API_KEY found. To query these tools with Claude, set your API key:")
>             print("  export ANTHROPIC_API_KEY=your-api-key-here")
>             return
>
>         await client.chat_loop()
>     finally:
>         await client.cleanup()
>
>
> if __name__ == "__main__":
>     # Ctrl-C exits at once; otherwise Python waits for the thread blocked in input().
>     signal.signal(signal.SIGINT, signal.SIG_DFL)
>     asyncio.run(main())
> ```
>
> Without an API key, the client still connects and lists the server's tools, so you can check the connection first.
>
> You can find the complete `client.py` file [here](https://github.com/modelcontextprotocol/quickstart-resources/blob/main/mcp-client-python/client.py).
>
> ## Key Components Explained
>
> ### 1. Client Initialization
>
> * The `MCPClient` class holds the connection, the tool list and the conversation
> * The Anthropic client is created only when it is first needed, so the MCP connection works without an API key
>
> ### 2. Server Connection
>
> * Accepts any command that starts a stdio server, with its arguments
> * Launches the server as a subprocess
> * Uses the newest protocol version that both sides support, falling back to the `2025-11-25` handshake for older servers
> * Lists the available tools once the connection is open
>
> ### 3. Query Processing
>
> * Keeps the conversation, so follow-up questions work
> * Runs every tool call of a turn, then answers them all in one message
> * Keeps looping while Claude asks for tools, up to `MAX_TOOL_TURNS`
> * Checks `stop_reason` to report cut-off and refused replies
>
> ### 4. Interactive Interface
>
> * Provides a simple command-line interface
> * `clear` starts a new conversation, and `quit` exits
> * A failing query is reported without ending the session
>
> ### 5. Resource Management
>
> * `cleanup` closes the connection and shuts the server subprocess down
> * `main` calls it in a `finally` block, so it also runs after an error
> * Ctrl-C stops the client at once, without running `cleanup`
>
> ## Common Customization Points
>
> 1. **Tool Handling**
>    * Modify `process_query()` to handle specific tool types
>    * Adjust `MAX_TOOL_TURNS` to allow more or fewer rounds of tool calls per query
>    * Add custom error handling for tool calls
>    * Implement tool-specific response formatting
> 2. **Response Processing**
>    * Customize how tool results are formatted
>    * Add response filtering or transformation
>    * Implement custom logging
> 3. **User Interface**
>    * Add a GUI or web interface
>    * Implement rich console output
>    * Add command history or auto-completion
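>
> As one example of custom logging, this sketch wraps a tool-calling function and logs how long each call takes. `with_logging`, `fake_call_tool` and the logger name are hypothetical.
>
> ```python theme={null}
> import asyncio
> import logging
> import time
>
> logger = logging.getLogger("mcp-client")  # hypothetical logger name
>
>
> def with_logging(call_tool):
>     """Hypothetical wrapper: log the duration of each call, even if it raises."""
>
>     async def wrapper(name: str, arguments: dict):
>         start = time.perf_counter()
>         try:
>             return await call_tool(name, arguments)
>         finally:
>             logger.info("tool %s took %.3fs", name, time.perf_counter() - start)
>
>     return wrapper
>
>
> async def fake_call_tool(name: str, arguments: dict) -> str:
>     """Hypothetical stand-in for self.client.call_tool."""
>     return f"{name} ok"
>
>
> logging.basicConfig(level=logging.INFO)
> print(asyncio.run(with_logging(fake_call_tool)("lookup", {})))  # lookup ok
> ```
>
> In `process_query()`, you could call `with_logging(self.client.call_tool)(tool_use.name, tool_use.input)` instead of calling `call_tool` directly.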
>
> ## Running the Client
>
> To run your client, pass it the command that starts the server:
>
> ```bash theme={null}
> uv run client.py uv --directory /path/to/server run server.py # Python server
> uv run client.py node /path/to/build/index.js # Node.js server
> ```
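>
> Everything after `client.py` becomes the server command. This sketch mimics how `main` and `connect_to_server` split it, using `shlex.split` to stand in for the shell; `split_server_command` is a hypothetical helper.
>
> ```python theme={null}
> import shlex
>
>
> def split_server_command(argv: list[str]) -> tuple[str, list[str]]:
>     """Hypothetical helper: return the (command, args) used to start the server."""
>     server_command = argv[1:]  # argv[0] is client.py itself
>     return server_command[0], server_command[1:]
>
>
> argv = shlex.split("client.py uv --directory /path/to/server run server.py")
> command, args = split_server_command(argv)
> print(command)  # uv
> print(args)  # ['--directory', '/path/to/server', 'run', 'server.py']
> ```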
>
> > [!NOTE]
> >
> > If you're continuing [the weather tutorial from the server quickstart](https://github.com/modelcontextprotocol/quickstart-resources/tree/main/weather-server-python), your command might look something like this: `uv run client.py uv --directory .../quickstart-resources/weather-server-python run weather.py`
>
> The client will:
>
> 1. Start the server and connect to it
> 2. List available tools
> 3. Start an interactive chat session where you can:
>    * Enter queries
>    * See tool executions
>    * Get responses from Claude
>
> Here's an example session with the client connected to the weather server from the server quickstart:
>
> ![](https://mintcdn.com/mcp/4ZXF1PrDkEaJvXpn/images/client-claude-cli-python.png?fit=max\&auto=format\&n=4ZXF1PrDkEaJvXpn\&q=85\&s=686d6e0ae7c54f807827db111eaed7d4)
>
> ## How It Works
>
> When you submit a query:
>
> 1. The client adds your query to the conversation
> 2. The conversation is sent to Claude along with the tool descriptions
> 3. Claude decides which tools (if any) to use
> 4. The client executes any requested tool calls through the server
> 5. Results are sent back to Claude, and steps 3 to 5 repeat while Claude keeps asking for tools, up to `MAX_TOOL_TURNS`
> 6. Claude provides a natural language response
> 7. The response is displayed to you
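>
> These steps can be traced without an API key or a server. In this simplified sketch, a scripted list of replies stands in for Claude and a local `add` function stands in for a server tool; both are hypothetical, and refusals and cut-off replies are left out.
>
> ```python theme={null}
> MAX_TOOL_TURNS = 10
> TOOLS = {"add": lambda a, b: a + b}  # hypothetical local tool
>
> # Hypothetical scripted replies: one tool request, then a final answer
> SCRIPT = [
>     {
>         "stop_reason": "tool_use",
>         "content": [{"type": "tool_use", "id": "t1", "name": "add", "input": {"a": 2, "b": 3}}],
>     },
>     {"stop_reason": "end_turn", "content": [{"type": "text", "text": "The sum is 5."}]},
> ]
>
>
> def run_query(query: str, script: list[dict]) -> list[dict]:
>     replies = iter(script)
>     messages = [{"role": "user", "content": query}]  # step 1
>     for turn in range(MAX_TOOL_TURNS + 1):
>         reply = next(replies)  # steps 2 and 3
>         if reply["stop_reason"] != "tool_use":
>             messages.append({"role": "assistant", "content": reply["content"]})  # step 6
>             break
>         if turn == MAX_TOOL_TURNS:
>             break
>         results = [  # step 4
>             {"type": "tool_result", "tool_use_id": b["id"], "content": str(TOOLS[b["name"]](**b["input"]))}
>             for b in reply["content"]
>             if b["type"] == "tool_use"
>         ]
>         messages.append({"role": "assistant", "content": reply["content"]})
>         messages.append({"role": "user", "content": results})  # step 5
>     return messages
>
>
> history = run_query("What is 2 + 3?", SCRIPT)
> print([message["role"] for message in history])  # ['user', 'assistant', 'user', 'assistant']
> print(history[-1]["content"][0]["text"])  # step 7: The sum is 5.
> ```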
>
> ## Best Practices
>
> 1. **Error Handling**
>    * Check `result.is_error`, because a failing tool returns a result rather than raising
>    * Check `stop_reason`, so a cut-off or refused reply is not mistaken for a complete one
>    * Keep the tool loop capped so a query that never settles still returns
>    * Provide meaningful error messages
>    * Gracefully handle connection issues
> 2. **Resource Management**
>    * Always close the connection, for example in a `finally` block
>    * Keep it open for as long as you need the server
>    * Handle server disconnections
> 3. **Security**
>    * Store API keys securely in `.env`
>    * Validate server responses
>    * Be cautious with tool permissions, because this client runs every tool call Claude requests without asking you first
> 4. **Tool Names**
>    * You can validate tool names against the [format in the specification](/specification/2026-07-28/server/tools#tool-names)
>    * An MCP client should not reject a tool name that conforms to that format
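>
> A minimal sketch of tool name validation, assuming names of 1 to 128 ASCII letters, digits, underscores, hyphens or dots. That pattern is an assumption, so check it against the linked specification; `is_valid_tool_name` is a hypothetical helper.
>
> ```python theme={null}
> import re
>
> # Assumed format: verify against the specification before relying on it.
> TOOL_NAME = re.compile(r"[A-Za-z0-9_.-]{1,128}")
>
>
> def is_valid_tool_name(name: str) -> bool:
>     """Hypothetical helper: True if the whole name matches the assumed format."""
>     return TOOL_NAME.fullmatch(name) is not None
>
>
> print(is_valid_tool_name("admin.tools.list"))  # True
> print(is_valid_tool_name("get user"))  # False
> ```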
>
> ## Troubleshooting
>
> ### Server Command Issues
>
> * Run the server command on its own first, to check that it starts
> * Use absolute paths if relative paths aren't working
> * For a Python server that is a `uv` project, use `uv --directory <folder> run <file>`, so that it runs with its own dependencies
> * On Windows, use forward slashes (`/`) or escaped backslashes (`\\`) in the path
>
> Example of correct usage:
>
> ```bash theme={null}
> # Relative path
> uv run client.py uv --directory ./weather run weather.py
>
> # Absolute path
> uv run client.py uv --directory /Users/username/projects/weather run weather.py
>
> # Windows path (either format works)
> uv run client.py uv --directory C:/projects/weather run weather.py
> uv run client.py uv --directory C:\\projects\\weather run weather.py
> ```
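>
> As a quick sanity check that the two Windows spellings name the same folder, this sketch compares them with `pathlib`, which treats repeated separators as one. It assumes the doubled backslashes reach the program unchanged.
>
> ```python theme={null}
> from pathlib import PureWindowsPath
>
> forward = PureWindowsPath("C:/projects/weather")
> escaped = PureWindowsPath(r"C:\\projects\\weather")  # doubled backslashes, as typed
>
> print(forward == escaped)  # True
> print(escaped.as_posix())  # C:/projects/weather
> ```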
>
> ### Response Timing
>
> * The first response might take up to 30 seconds to return
> * This is normal and happens while:
>   * The server initializes
>   * Claude processes the query
>   * The tools run
> * Subsequent responses are typically faster
> * Don't interrupt the process during this initial waiting period
>
> ### Common Error Messages
>
> If you see:
>
> * `FileNotFoundError`: Ensure the command (`uv`, `node`) is available
> * `Connection closed`: Check your server path, and run the server command directly to see whether it starts
> * `Tool execution failed`: Verify the tool's required environment variables are set
> * `Timeout error`: Consider raising `read_timeout_seconds` on the `Client`
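>
> To catch the `FileNotFoundError` case early, you could check that the command exists before connecting. This is a sketch using `shutil.which`; the `check_command` helper and its message are hypothetical.
>
> ```python theme={null}
> import shutil
> import sys
>
>
> def check_command(server_command: list[str]) -> str | None:
>     """Hypothetical helper: return an error message, or None if the command exists."""
>     if shutil.which(server_command[0]) is None:
>         return f"Command not found: {server_command[0]}"
>     return None
>
>
> print(check_command([sys.executable, "server.py"]))  # None
> print(check_command(["no-such-command-xyz"]))  # Command not found: no-such-command-xyz
> ```
>
> This only checks the executable. A wrong server path still shows up later, when the server fails to start.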

> [tab] TypeScript
>
> [You can find the complete code for this tutorial here.](https://github.com/modelcontextprotocol/quickstart-resources/tree/main/mcp-client-typescript)
>
> ## System Requirements
>
> Before starting, ensure your system meets these requirements:
>
> * macOS, Windows, or Linux computer
> * Node.js 24 or higher installed
> * Latest version of `npm` installed
> * [TypeScript MCP SDK](https://github.com/modelcontextprotocol/typescript-sdk) 2.0.0 or higher (see the [SDK documentation](https://ts.sdk.modelcontextprotocol.io/v2/))
>
> ## Setting Up Your Environment
>
> First, let's create and set up our project:
>
> ```bash macOS/Linux theme={null}
> # Create project directory
> mkdir mcp-client-typescript
> cd mcp-client-typescript
>
> # Initialize npm project
> npm init -y
>
> # Install dependencies
> npm install @anthropic-ai/sdk @modelcontextprotocol/client dotenv
>
> # Install dev dependencies
> npm install -D @types/node typescript
>
> # Create source file
> touch index.ts
> ```
>
> ```powershell Windows theme={null}
> # Create project directory
> md mcp-client-typescript
> cd mcp-client-typescript
>
> # Initialize npm project
> npm init -y
>
> # Install dependencies
> npm install @anthropic-ai/sdk @modelcontextprotocol/client dotenv
>
> # Install dev dependencies
> npm install -D @types/node typescript
>
> # Create source file
> new-item index.ts
> ```
>
> Update your `package.json` to set `"type": "module"` and add a build script:
>
> ```json package.json theme={null}
> {
>   "type": "module",
>   "scripts": {
>     "build": "tsc && node -e \"require('fs').chmodSync('build/index.js', '755')\""
>   }
> }
> ```
>
> Create a `tsconfig.json` in the root of your project:
>
> ```json tsconfig.json theme={null}
> {
>   "compilerOptions": {
>     "target": "ES2022",
>     "module": "Node16",
>     "moduleResolution": "Node16",
>     "types": ["node"],
>     "outDir": "./build",
>     "rootDir": "./",
>     "strict": true,
>     "esModuleInterop": true,
>     "skipLibCheck": true,
>     "forceConsistentCasingInFileNames": true
>   },
>   "include": ["index.ts"],
>   "exclude": ["node_modules"]
> }
> ```
>
> ## Setting Up Your API Key
>
> You'll need an Anthropic API key from the [Claude Console](https://platform.claude.com/keys/api-keys).
>
> Create a `.env` file to store it:
>
> ```bash theme={null}
> echo "ANTHROPIC_API_KEY=your-api-key-goes-here" > .env
> ```
>
> Add `.env` to your `.gitignore`:
>
> ```bash theme={null}
> echo ".env" >> .gitignore
> ```
>
> > [!WARNING]
> >
> > Keep your `ANTHROPIC_API_KEY` secret! Never commit it to version control or share it.
>
> ## Creating the Client
>
> ### Imports and Setup
>
> First, let's set up our imports and constants in `index.ts`:
>
> ```typescript theme={null}
> import Anthropic from "@anthropic-ai/sdk";
>
> import { Client, ProtocolError } from "@modelcontextprotocol/client";
> import type { CallToolResult } from "@modelcontextprotocol/client";
> import { StdioClientTransport } from "@modelcontextprotocol/client/stdio";
> import readline from "readline/promises";
>
> import dotenv from "dotenv";
>
> dotenv.config({ quiet: true }); // load environment variables from .env
>
> const ANTHROPIC_MODEL = "claude-haiku-5-5";
> // The model thinks adaptively unless told otherwise, and max_tokens caps thinking
> // plus the reply, so leave room for both.
> const MAX_TOKENS = 10000;
> const MAX_TOOL_TURNS = 10;
> const SYSTEM_PROMPT =
>   "You are a helpful assistant. Use the available tools when they help answer the question.";
>
> type ImageMediaType = Anthropic.Base64ImageSource["media_type"];
> // Image types the Messages API accepts.
> const SUPPORTED_IMAGE_TYPES = new Set<string>([
>   "image/jpeg",
>   "image/png",
>   "image/gif",
>   "image/webp",
> ] satisfies ImageMediaType[]);
> ```
>
> ### Basic Client Structure
>
> Next, let's create the class that holds the connection and the conversation:
>
> ```typescript theme={null}
> class MCPClient {
>   private mcp: Client;
>   private _anthropic: Anthropic | null = null;
>   private transport: StdioClientTransport | null = null;
>   private tools: Anthropic.Tool[] = [];
>   private messages: Anthropic.MessageParam[] = [];
>
>   constructor() {
>     // 'auto' probes server/discover, falling back to the 2025-11-25 handshake.
>     // The SDK's default is 'legacy'.
>     this.mcp = new Client(
>       { name: "mcp-client-typescript", version: "1.0.0" },
>       { versionNegotiation: { mode: "auto" } },
>     );
>   }
>
>   private get anthropic(): Anthropic {
>     // Lazy-initialize Anthropic client when needed
>     return (this._anthropic ??= new Anthropic({
>       apiKey: process.env.ANTHROPIC_API_KEY,
>     }));
>   }
> }
> ```
>
> Your program talks to the server through a single object, `Client`, which has methods for listing tools and calling them. `messages` holds the conversation, so Claude can answer follow-up questions.
>
> The methods in the following sections go inside the `MCPClient` class, so indent them one level when you add them.
>
> ### Server Connection Management
>
> Next, we'll add the method that connects to a server:
>
> ```typescript theme={null}
> /**
>  * Connect to an MCP server
>  *
>  * @param serverCommand - The command that starts the server, and its arguments
>  */
> async connectToServer(serverCommand: string[]) {
>   try {
>     this.transport = new StdioClientTransport({
>       command: serverCommand[0],
>       args: serverCommand.slice(1),
>     });
>     await this.mcp.connect(this.transport);
>
>     // The tools are listed once, here; this client doesn't follow later changes.
>     const toolsResult = await this.mcp.listTools();
>     this.tools = toolsResult.tools.map((tool) => {
>       return {
>         name: tool.name,
>         description: tool.description,
>         input_schema: tool.inputSchema,
>       };
>     });
>     console.log(
>       "Connected to server with tools:",
>       this.tools.map(({ name }) => name),
>     );
>   } catch (e) {
>     console.log("Failed to connect to MCP server: ", e);
>     throw e;
>   }
> }
> ```
>
> `StdioClientTransport` takes the command that starts the server. `connect` launches the server as a subprocess, talks to it over stdio, and negotiates a protocol version with it. The connection stays open until `cleanup` closes it.
>
> ### Converting Tool Results
>
> MCP and the Messages API use different content blocks, so a tool result has to be converted before it goes to Claude. Add this function above the `MCPClient` class:
>
> ```typescript theme={null}
> /**
>  * Translate an MCP tool result into content for an Anthropic tool_result.
>  *
>  * MCP and Anthropic content blocks differ, so each kind is converted. A kind
>  * the model cannot take becomes a placeholder rather than vanishing, so the
>  * model knows something was there.
>  */
> function toolResultContent(
>   result: CallToolResult,
> ): Array<Anthropic.TextBlockParam | Anthropic.ImageBlockParam> {
>   let content: Array<Anthropic.TextBlockParam | Anthropic.ImageBlockParam> = [];
>   for (const block of result.content) {
>     if (block.type === "text") {
>       content.push({ type: "text", text: block.text });
>     } else if (
>       block.type === "image" &&
>       SUPPORTED_IMAGE_TYPES.has(block.mimeType)
>     ) {
>       content.push({
>         type: "image",
>         source: {
>           type: "base64",
>           media_type: block.mimeType as ImageMediaType,
>           data: block.data,
>         },
>       });
>     } else if (block.type === "resource" && "text" in block.resource) {
>       content.push({ type: "text", text: block.resource.text });
>     } else {
>       content.push({
>         type: "text",
>         text: `[unsupported result type: ${block.type}]`,
>       });
>     }
>   }
>
>   content = content.filter(
>     (block) => block.type !== "text" || block.text !== "",
>   );
>   if (
>     result.structuredContent !== undefined &&
>     !result.content.some((block) => block.type === "text" && block.text !== "")
>   ) {
>     content.push({
>       type: "text",
>       text: JSON.stringify(result.structuredContent),
>     });
>   }
>
>   return content;
> }
> ```
>
> Text and supported images are passed on, and a text resource becomes its text. Anything else, such as audio, becomes a placeholder. Empty text is dropped, because the Messages API rejects empty text blocks. If a result has structured content but no text, Claude gets the structured content as JSON.
>
> ### Query Processing Logic
>
> Now let's add the core functionality for processing queries and handling tool calls:
>
> ```typescript theme={null}
> /**
>  * Process a query using Claude and available tools
>  *
>  * @param query - The user's input query
>  * @returns Processed response as a string
>  */
> async processQuery(query: string) {
>   const historyLength = this.messages.length;
>   this.messages.push({ role: "user", content: query });
>   const finalText: string[] = [];
>
>   for (let turn = 0; turn <= MAX_TOOL_TURNS; turn++) {
>     const response = await this.anthropic.messages.create({
>       model: ANTHROPIC_MODEL,
>       max_tokens: MAX_TOKENS,
>       system: SYSTEM_PROMPT,
>       messages: this.messages,
>       tools: this.tools,
>     });
>
>     if (response.stop_reason === "refusal") {
>       // Drop the refused query so a follow-up doesn't send it again.
>       this.messages.length = historyLength;
>       finalText.push("[The model declined to answer; the query is not kept in history]");
>       break;
>     }
>
>     for (const block of response.content) {
>       if (block.type === "text") finalText.push(block.text);
>     }
>
>     if (response.stop_reason === "max_tokens") {
>       finalText.push("[Reply cut off at the max_tokens limit]");
>       break;
>     }
>     if (response.stop_reason !== "tool_use") {
>       // The API rejects an empty assistant message, so an empty reply isn't kept.
>       if (response.content.length > 0) {
>         this.messages.push({ role: "assistant", content: response.content });
>       }
>       break;
>     }
>     if (turn === MAX_TOOL_TURNS) {
>       finalText.push(`[Stopped after ${MAX_TOOL_TURNS} tool-use turns]`);
>       break;
>     }
>
>     const toolResults: Anthropic.ToolResultBlockParam[] = [];
>     for (const toolUse of response.content) {
>       if (toolUse.type !== "tool_use") continue;
>       const toolArgs = toolUse.input as { [x: string]: unknown } | undefined;
>       finalText.push(
>         `[Calling tool ${toolUse.name} with args ${JSON.stringify(toolArgs)}]`,
>       );
>       let result: CallToolResult;
>       try {
>         // callTool validates the result against the declared schema.
>         result = await this.mcp.callTool({
>           name: toolUse.name,
>           arguments: toolArgs,
>         });
>       } catch (error) {
>         if (!(error instanceof ProtocolError)) throw error;
>         // A rejected call is the model's mistake to correct, so it goes back
>         // as a failed tool_result rather than ending the query. Every
>         // tool_use still needs a matching result.
>         finalText.push(`[${toolUse.name} failed: ${error.message}]`);
>         toolResults.push({
>           type: "tool_result",
>           tool_use_id: toolUse.id,
>           content: `Tool call ${toolUse.name} failed: ${error.message}`,
>           is_error: true,
>         });
>         continue;
>       }
>
>       // structuredContent is data the application can use directly.
>       if (Array.isArray(result.structuredContent)) {
>         finalText.push(
>           `[${toolUse.name} returned ${result.structuredContent.length} items]`,
>         );
>       }
>
>       toolResults.push({
>         type: "tool_result",
>         tool_use_id: toolUse.id,
>         content: toolResultContent(result),
>         is_error: result.isError === true,
>       });
>     }
>
>     this.messages.push({ role: "assistant", content: response.content });
>     this.messages.push({ role: "user", content: toolResults });
>   }
>
>   return finalText.join("\n");
> }
> ```
>
> The method sends the conversation to Claude and loops while Claude asks for tools. Each turn replays the assistant message exactly as Claude returned it, thinking blocks included, and answers all of its `tool_use` blocks in a single user message. The Messages API rejects a conversation where those two do not line up.
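>
> To see what lining up means in practice, here is a minimal sketch that finds `tool_use` blocks with no matching `tool_result`. The `Block` type is a simplified stand-in for the SDK's block types, and `unansweredToolUses` and the ids are hypothetical names used only for illustration.
>
> ```typescript theme={null}
> // Simplified, hypothetical block shapes; the SDK's types carry more fields.
> type Block =
>   | { type: "text"; text: string }
>   | { type: "tool_use"; id: string }
>   | { type: "tool_result"; tool_use_id: string };
>
> // Hypothetical helper: ids of tool_use blocks the next user message leaves unanswered.
> function unansweredToolUses(assistant: Block[], user: Block[]): string[] {
>   const answered = new Set<string>();
>   for (const block of user) {
>     if (block.type === "tool_result") answered.add(block.tool_use_id);
>   }
>   const missing: string[] = [];
>   for (const block of assistant) {
>     if (block.type === "tool_use" && !answered.has(block.id)) missing.push(block.id);
>   }
>   return missing;
> }
>
> const assistantTurn: Block[] = [
>   { type: "text", text: "Let me check both." },
>   { type: "tool_use", id: "call_a" },
>   { type: "tool_use", id: "call_b" },
> ];
> const userTurn: Block[] = [{ type: "tool_result", tool_use_id: "call_a" }];
>
> console.log(unansweredToolUses(assistantTurn, userTurn).join(", ")); // call_b
> ```
>
> An empty result means every call was answered. This is why `processQuery` pushes a failed `tool_result` instead of skipping a call that was rejected.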
>
> `stop_reason` says why Claude stopped, and the client handles each case:
>
> * `tool_use`: Claude wants to call tools. The client runs them and continues the loop, for up to `MAX_TOOL_TURNS` rounds.
> * `max_tokens`: the reply was cut off. The client shows the partial reply, says that it is incomplete, and doesn't keep it in the conversation.
> * `refusal`: Claude declined to answer. The client says so, and removes the query from the conversation.
> * Anything else, usually `end_turn`: the client treats the reply as complete.
>
> Without these checks, a refused or cut-off reply could look like an empty answer.
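>
> The branching on `stop_reason` can be sketched as a small pure function, which makes each case easy to test without calling the API. The `nextStep` function and the `NextStep` labels are hypothetical names, not part of either SDK.
>
> ```typescript theme={null}
> // Hypothetical labels for what the client does after a reply.
> type NextStep = "run_tools" | "stop_at_cap" | "show_partial" | "drop_query" | "done";
>
> function nextStep(stopReason: string | null, turn: number, maxToolTurns: number): NextStep {
>   switch (stopReason) {
>     case "refusal":
>       return "drop_query";
>     case "max_tokens":
>       return "show_partial";
>     case "tool_use":
>       // Turns count from 0, so turn === maxToolTurns means the budget is used up.
>       return turn < maxToolTurns ? "run_tools" : "stop_at_cap";
>     default:
>       // end_turn and anything unrecognized count as a complete reply.
>       return "done";
>   }
> }
>
> console.log(nextStep("tool_use", 0, 10)); // run_tools
> console.log(nextStep("tool_use", 10, 10)); // stop_at_cap
> console.log(nextStep("end_turn", 3, 10)); // done
> ```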
>
> A tool call can fail in two ways. If the tool itself fails, `callTool` returns a result with `isError` set. If the server rejects the call, or the result doesn't match the tool's output schema, `callTool` throws a `ProtocolError`. Both go back to Claude as a failed tool result, so it can correct itself and try again. Any other error, such as a closed connection or a timeout, ends the query and is shown to the user.
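>
> A minimal sketch of these failure paths on their own, assuming a stand-in `FakeProtocolError` class in place of the SDK's `ProtocolError` and a simplified result type. `runTool` is a hypothetical helper.
>
> ```typescript theme={null}
> // Hypothetical stand-ins for the SDK's ProtocolError and CallToolResult.
> class FakeProtocolError extends Error {}
> type FakeToolResult = { text: string; isError?: boolean };
>
> type ToolResultBlock = {
>   type: "tool_result";
>   tool_use_id: string;
>   content: string;
>   is_error: boolean;
> };
>
> async function runTool(
>   toolUseId: string,
>   call: () => Promise<FakeToolResult>,
> ): Promise<ToolResultBlock> {
>   try {
>     const result = await call();
>     // The call went through; forward the tool's own error flag.
>     return {
>       type: "tool_result",
>       tool_use_id: toolUseId,
>       content: result.text,
>       is_error: result.isError === true,
>     };
>   } catch (error) {
>     // Errors such as a closed connection propagate and end the query.
>     if (!(error instanceof FakeProtocolError)) throw error;
>     // The call was rejected; report it so the model can try again.
>     return {
>       type: "tool_result",
>       tool_use_id: toolUseId,
>       content: `Tool call failed: ${error.message}`,
>       is_error: true,
>     };
>   }
> }
>
> runTool("call_1", async () => {
>   throw new FakeProtocolError("unknown argument");
> }).then((block) => console.log(block.content)); // Tool call failed: unknown argument
> ```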
>
> ### Interactive Chat Interface
>
> Now we'll add the chat loop and cleanup functionality:
>
> ```typescript theme={null}
> /**
>  * Run an interactive chat loop
>  */
> async chatLoop() {
>   const rl = readline.createInterface({
>     input: process.stdin,
>     output: process.stdout,
>   });
>   // rl.question() doesn't reject on stdin EOF on its own; wire its close
>   // event to an AbortSignal so EOF (Ctrl-D) unblocks it.
>   const ac = new AbortController();
>   const onClose = () => ac.abort();
>   rl.on("close", onClose);
>   // In a terminal, readline takes Ctrl-C itself; exit at once, as the other clients do.
>   rl.on("SIGINT", () => process.exit(130));
>
>   try {
>     console.log("\nMCP Client Started!");
>     console.log("Type your queries, 'clear' to forget the conversation, or 'quit' to exit.");
>
>     while (true) {
>       let message: string;
>       try {
>         message = (await rl.question("\nQuery: ", { signal: ac.signal })).trim();
>       } catch {
>         break;
>       }
>
>       if (message.toLowerCase() === "quit") break;
>       if (!message) continue;
>       if (message.toLowerCase() === "clear") {
>         this.messages = [];
>         console.log("\nConversation cleared.");
>         continue;
>       }
>
>       const historyLength = this.messages.length;
>       try {
>         const response = await this.processQuery(message);
>         console.log("\n" + response);
>       } catch (e) {
>         // Drop the failed query so a follow-up doesn't send it again.
>         this.messages.length = historyLength;
>         console.log(`\nError: ${e instanceof Error ? e.message : String(e)}`);
>       }
>     }
>   } finally {
>     rl.off("close", onClose);
>     rl.close();
>   }
> }
> ```
>
> ```typescript theme={null}
> /**
>  * Clean up resources
>  */
> async cleanup() {
>   await this.mcp.close();
> }
> ```
>
> Pressing Ctrl-D closes the input, which ends the loop, so the client shuts the server down before it exits. Ctrl-C stops the client at once.
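>
> You can try the end-of-input handling without a terminal. This sketch uses an in-memory `PassThrough` stream as a stand-in for stdin, where ending the stream plays the part of Ctrl-D. `askOnce` is a hypothetical helper.
>
> ```typescript theme={null}
> import * as readline from "node:readline/promises";
> import { PassThrough } from "node:stream";
>
> // Hypothetical helper: resolves to the first line, or null if input ends first.
> async function askOnce(input: NodeJS.ReadableStream): Promise<string | null> {
>   const rl = readline.createInterface({ input });
>   const ac = new AbortController();
>   // End of input closes the interface, which aborts the pending question.
>   rl.on("close", () => ac.abort());
>   try {
>     return await rl.question("Query: ", { signal: ac.signal });
>   } catch {
>     return null;
>   } finally {
>     rl.close();
>   }
> }
>
> const emptyInput = new PassThrough();
> emptyInput.end(); // End of input with no line, like pressing Ctrl-D at the prompt.
> askOnce(emptyInput).then((answer) => console.log(answer)); // null
> ```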
>
> ### Main Entry Point
>
> Finally, we'll add the main execution logic, outside the class:
>
> ```typescript theme={null}
> async function main() {
>   if (process.argv.length < 3) {
>     console.error("Usage: node build/index.js <server_command> [args...]");
>     process.exitCode = 1;
>     return;
>   }
>   const mcpClient = new MCPClient();
>   try {
>     await mcpClient.connectToServer(process.argv.slice(2));
>
>     // Check if we have a valid API key to continue
>     const apiKey = process.env.ANTHROPIC_API_KEY;
>     if (!apiKey) {
>       console.log(
>         "\nNo ANTHROPIC_API_KEY found. To query these tools with Claude, set your API key:",
>       );
>       console.log("  export ANTHROPIC_API_KEY=your-api-key-here");
>       return;
>     }
>
>     await mcpClient.chatLoop();
>   } catch (e) {
>     console.error("Error:", e);
>     await mcpClient.cleanup();
>     process.exit(1);
>   } finally {
>     await mcpClient.cleanup();
>     process.exit(0);
>   }
> }
>
> main();
> ```
>
> Without an API key, the client still connects and lists the server's tools, so you can check the connection first.
>
> You can find the complete `index.ts` file [here](https://github.com/modelcontextprotocol/quickstart-resources/blob/main/mcp-client-typescript/index.ts).
>
> ## Running the Client
>
> To run your client, build it, then pass it the command that starts the server:
>
> ```bash theme={null}
> # Build TypeScript
> npm run build
>
> # Run the client
> node build/index.js uv --directory /path/to/server run server.py # Python server
> node build/index.js node /path/to/build/index.js # Node.js server
> ```
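>
> Everything after `build/index.js` is the server's command line. As a rough sketch, assuming the first word is the executable and the rest are its arguments, the split looks like this. `parseServerCommand` is a hypothetical helper, not code from the client.
>
> ```typescript theme={null}
> // Hypothetical helper: argv[0] is the node binary and argv[1] is the client script.
> function parseServerCommand(argv: string[]): { command: string; args: string[] } {
>   const [command, ...args] = argv.slice(2);
>   if (!command) {
>     throw new Error("Usage: node build/index.js <server_command> [args...]");
>   }
>   return { command, args };
> }
>
> const server = parseServerCommand([
>   "node", "build/index.js", "uv", "--directory", "/path/to/server", "run", "server.py",
> ]);
> console.log(server.command); // uv
> console.log(server.args.join(" ")); // --directory /path/to/server run server.py
> ```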
>
> > [!NOTE]
> >
> > If you're continuing [the weather tutorial from the server quickstart](https://github.com/modelcontextprotocol/quickstart-resources/tree/main/weather-server-typescript), your command might look something like this: `node build/index.js node .../quickstart-resources/weather-server-typescript/build/index.js`
>
> **The client will:**
>
> 1. Start the server and connect to it
> 2. List available tools
> 3. Start an interactive chat session where you can:
>    * Enter queries
>    * See tool executions
>    * Get responses from Claude
>
> ## How It Works
>
> When you submit a query:
>
> 1. The client adds your query to the conversation
> 2. The conversation is sent to Claude along with the tool descriptions
> 3. Claude decides which tools (if any) to use
> 4. The client executes any requested tool calls through the server
> 5. Results are sent back to Claude, and steps 3 to 5 repeat while Claude keeps asking for tools, for up to `MAX_TOOL_TURNS` rounds
> 6. Claude provides a natural language response
> 7. The response is displayed to you
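>
> These steps can be sketched without a network connection by swapping in a fake model and a fake tool. This is a simplified outline rather than the client's actual code: history entries are plain strings, and `answer`, `fakeModel`, and the `get_forecast` tool name are assumptions made for illustration.
>
> ```typescript theme={null}
> // Simplified, hypothetical reply shape: either tool calls or a final text.
> type Reply = { toolCalls: string[]; text: string };
>
> function answer(
>   query: string,
>   model: (conversation: string[]) => Reply,
>   runTool: (toolName: string) => string,
>   maxToolTurns: number,
> ): string {
>   const conversation = [`user: ${query}`]; // Step 1
>   for (let turn = 0; turn <= maxToolTurns; turn++) {
>     const reply = model(conversation); // Steps 2 and 3
>     if (reply.toolCalls.length === 0) return reply.text; // Step 6
>     if (turn === maxToolTurns) break; // The cap stops a query that never settles.
>     const results = reply.toolCalls.map((toolName) => runTool(toolName)); // Step 4
>     conversation.push(`assistant: call ${reply.toolCalls.join(", ")}`);
>     conversation.push(`user: ${results.join(", ")}`); // Step 5
>   }
>   return `[Stopped after ${maxToolTurns} tool-use turns]`;
> }
>
> // Hypothetical model: asks for one tool, then answers.
> const fakeModel = (conversation: string[]): Reply =>
>   conversation.length === 1
>     ? { toolCalls: ["get_forecast"], text: "" }
>     : { toolCalls: [], text: "It will be sunny." };
>
> console.log(answer("Weather?", fakeModel, () => "sunny", 10)); // It will be sunny.
> ```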
>
> ## Best practices
>
> 1. **Error Handling**
>    * Use TypeScript's type system to catch errors at compile time
>    * Check `result.isError`, because a failing tool returns a result rather than throwing
>    * Check `stop_reason`, so a cut-off or refused reply is not mistaken for a complete one
>    * Keep the tool loop capped so a query that never settles still returns
>    * Provide meaningful error messages
>    * Gracefully handle connection issues
> 2. **Resource Management**
>    * Always close the connection, for example in a `finally` block
>    * Keep it open for as long as you need the server
>    * Handle server disconnections
> 3. **Security**
>    * Store API keys securely in `.env`
>    * Validate server responses
>    * Be cautious with tool permissions
> 4. **Tool Names**
>    * Tool names can be validated against the [format in the specification](/specification/2026-07-28/server/tools#tool-names)
>    * If a tool name conforms to the specified format, it should not fail validation by an MCP client
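>
> A minimal sketch of tool name validation, assuming the format allows 1 to 128 characters drawn from ASCII letters, digits, `_`, `-`, and `.`. Check that assumption against the tool names section of the specification before relying on it. `isValidToolName` is a hypothetical helper.
>
> ```typescript theme={null}
> // Assumed format: 1 to 128 ASCII letters, digits, underscores, dots, or hyphens.
> const TOOL_NAME_PATTERN = /^[A-Za-z0-9_.-]{1,128}$/;
>
> // Hypothetical helper.
> function isValidToolName(toolName: string): boolean {
>   return TOOL_NAME_PATTERN.test(toolName);
> }
>
> console.log(isValidToolName("admin.tools.list")); // true
> console.log(isValidToolName("get forecast")); // false
> ```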
>
> ## Troubleshooting
>
> ### Server Command Issues
>
> * Run the server command on its own first, to check that it starts
> * Use absolute paths if relative paths aren't working
> * For a Python server that is a `uv` project, use `uv --directory <folder> run <file>`, so that it runs with its own dependencies
> * On Windows, use forward slashes (`/`) or escaped backslashes (`\\`) in the path
>
> Example of correct usage:
>
> ```bash theme={null}
> # Relative path
> node build/index.js node ./weather/build/index.js
>
> # Absolute path
> node build/index.js node /Users/username/projects/weather/build/index.js
>
> # Windows path (either format works)
> node build/index.js node C:/projects/weather/build/index.js
> node build/index.js node C:\\projects\\weather\\build\\index.js
> ```
>
> ### Response Timing
>
> * The first response might take up to 30 seconds to return
> * This is normal and happens while:
>   * The server initializes
>   * Claude processes the query
>   * Tools run
> * Subsequent responses are typically faster
> * Don't interrupt the process during this initial waiting period
>
> ### Common Error Messages
>
> If you see:
>
> * `Error: Cannot find module`: Check your build folder and ensure TypeScript compilation succeeded
> * `spawn uv ENOENT` or `spawn node ENOENT`: Ensure the command (`uv`, `node`) is installed and on your `PATH`
> * `Connection closed`: Check your server path, and run the server command directly to see whether it starts
> * `Tool execution failed`: Verify the tool's required environment variables are set
> * `No ANTHROPIC_API_KEY found`: Check your `.env` file and environment variables
> * `TypeError`: Ensure you're using the correct types for tool arguments
> * `BadRequestError`: Ensure you have enough credits to access the Anthropic API
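>
> If you want the client to print these hints itself, one option is to match on the error message. This sketch assumes the messages reach your `catch` block with the wording listed here, which may change between SDK versions. `HINTS` and `hintFor` are hypothetical names.
>
> ```typescript theme={null}
> // Assumed message wording; adjust the patterns to the errors you actually see.
> const HINTS: Array<[RegExp, string]> = [
>   [/spawn \S+ ENOENT/, "Check that the server command is installed and on your PATH."],
>   [/Connection closed/, "Run the server command directly to see whether it starts."],
>   [/Cannot find module/, "Check your build folder and rebuild."],
> ];
>
> // Hypothetical helper: returns the first matching hint, or undefined.
> function hintFor(error: unknown): string | undefined {
>   const message = error instanceof Error ? error.message : String(error);
>   return HINTS.find(([pattern]) => pattern.test(message))?.[1];
> }
>
> console.log(hintFor(new Error("spawn uv ENOENT")));
> // Check that the server command is installed and on your PATH.
> ```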

> [tab] C#
>
> [You can find the complete code for this tutorial here.](https://github.com/modelcontextprotocol/csharp-sdk/tree/main/samples/QuickstartClient)
>
> ## System Requirements
>
> Before starting, ensure your system meets these requirements:
>
> * .NET 10.0 or higher
> * Anthropic API key (Claude)
> * Windows, Linux, or macOS
>
> ## Setting up your environment
>
> First, create a new .NET project:
>
> ```bash theme={null}
> dotnet new console -n QuickstartClient
> cd QuickstartClient
> ```
>
> Then, add the required dependencies to your project:
>
> ```bash theme={null}
> dotnet add package ModelContextProtocol
> dotnet add package Anthropic
> dotnet add package Microsoft.Extensions.Hosting
> dotnet add package Microsoft.Extensions.AI
> ```
>
> ## Setting up your API key
>
> You'll need an Anthropic API key from the [Claude Console](https://platform.claude.com/keys/api-keys).
>
> ```bash theme={null}
> dotnet user-secrets init
> dotnet user-secrets set "ANTHROPIC_API_KEY" "<your key here>"
> ```
>
> ## Creating the Client
>
> ### Basic Client Structure
>
> First, let's add the imports and set up configuration in `Program.cs`:
>
> ```csharp theme={null}
> using Anthropic;
> using Microsoft.Extensions.AI;
> using Microsoft.Extensions.Configuration;
> using Microsoft.Extensions.Hosting;
> using ModelContextProtocol.Client;
>
> var builder = Host.CreateApplicationBuilder(args);
>
> builder.Configuration
>     .AddEnvironmentVariables()
>     .AddUserSecrets<Program>();
> ```
>
> This is the start of a .NET console application that can read the API key from environment variables or user secrets.
>
> Next, we'll set up the MCP client:
>
> ```csharp theme={null}
> var (command, arguments) = GetCommandAndArguments(args);
>
> var clientTransport = new StdioClientTransport(new()
> {
>     Name = "Demo Server",
>     Command = command,
>     Arguments = arguments,
> });
>
> await using var mcpClient = await McpClient.CreateAsync(clientTransport);
>
> var tools = await mcpClient.ListToolsAsync();
> foreach (var tool in tools)
> {
>     Console.WriteLine($"Connected to server with tools: {tool.Name}");
> }
> ```
>
> Add this function at the end of the `Program.cs` file:
>
> ```csharp theme={null}
> static (string command, string[] arguments) GetCommandAndArguments(string[] args)
> {
>     return args switch
>     {
>         [var script] when script.EndsWith(".py") => ("python", args),
>         [var script] when script.EndsWith(".js") => ("node", args),
>         [var script] when Directory.Exists(script) || (File.Exists(script) && script.EndsWith(".csproj")) => ("dotnet", ["run", "--project", script, "--no-build"]),
>         _ => throw new NotSupportedException("An unsupported server script was provided. Supported scripts are .py, .js, or .csproj")
>     };
> }
> ```
>
> This creates an MCP client that connects to the server passed as a command-line argument, then lists that server's tools.
>
> ### Query processing logic
>
> Now let's add the core functionality for processing queries and handling tool calls:
>
> ```csharp theme={null}
> using var anthropicClient = new AnthropicClient(new() { ApiKey = builder.Configuration["ANTHROPIC_API_KEY"] })
>     .AsIChatClient("claude-haiku-5-5")
>     .AsBuilder()
>     .UseFunctionInvocation()
>     .Build();
>
> var options = new ChatOptions
> {
>     MaxOutputTokens = 10000,
>     Tools = [.. tools]
> };
>
> Console.ForegroundColor = ConsoleColor.Green;
> Console.WriteLine("MCP Client Started!");
> Console.ResetColor();
>
> PromptForInput();
> while (Console.ReadLine() is string query && !"exit".Equals(query, StringComparison.OrdinalIgnoreCase))
> {
>     if (string.IsNullOrWhiteSpace(query))
>     {
>         PromptForInput();
>         continue;
>     }
>
>     await foreach (var message in anthropicClient.GetStreamingResponseAsync(query, options))
>     {
>         Console.Write(message);
>     }
>     Console.WriteLine();
>
>     PromptForInput();
> }
>
> static void PromptForInput()
> {
>     Console.WriteLine("Enter a command (or 'exit' to quit):");
>     Console.ForegroundColor = ConsoleColor.Cyan;
>     Console.Write("> ");
>     Console.ResetColor();
> }
> ```
>
> ## Key Components Explained
>
> ### 1. Client Initialization
>
> * The client is created with `McpClient.CreateAsync()`, which connects through the `StdioClientTransport` that holds the command used to run the server.
>
> ### 2. Server Connection
>
> * Supports Python, Node.js, and .NET servers.
> * Chooses the command that starts the server (`python`, `node`, or `dotnet`) from the path passed as an argument.
> * Uses stdio to communicate with the server.
> * Initializes the session and lists the available tools.
>
> ### 3. Query Processing
>
> * Uses [Microsoft.Extensions.AI](https://learn.microsoft.com/dotnet/ai/ai-extensions) for the chat client.
> * Configures the `IChatClient` to use automatic tool (function) invocation.
> * The client reads user input and sends it to Claude.
> * When Claude asks for a tool, the client calls it on the server and sends the result back to Claude.
> * The client displays Claude's response to the user.
>
> ## Running the Client
>
> To run your client with any MCP server:
>
> ```bash theme={null}
> dotnet run -- path/to/server.csproj # .NET server
> dotnet run -- path/to/server.py # Python server
> dotnet run -- path/to/server.js # Node.js server
> ```
>
> > [!NOTE]
> >
> > If you're continuing the weather tutorial from the server quickstart, your command might look something like this: `dotnet run -- path/to/QuickstartWeatherServer`. The client starts .NET servers with `--no-build`, so build the server project first.
>
> The client will:
>
> 1. Connect to the specified server
> 2. List available tools
> 3. Start an interactive chat session where you can:
>    * Enter queries
>    * Get responses from Claude
> 4. End the session when you type `exit`
>
> Here's what it should look like when connected to the weather server from the quickstart:
>
> ![](https://mintcdn.com/mcp/4ZXF1PrDkEaJvXpn/images/quickstart-dotnet-client.png?fit=max\&auto=format\&n=4ZXF1PrDkEaJvXpn\&q=85\&s=fcf28dde150d6db879402ad8150c6b23)

> [tab] Ruby
>
> [You can find the complete code for this tutorial here.](https://github.com/modelcontextprotocol/quickstart-resources/tree/main/mcp-client-ruby)
>
> ## System Requirements
>
> Before starting, ensure your system meets these requirements:
>
> * macOS, Windows, or Linux computer
> * Ruby 3.2.0 or higher installed (required by the [Anthropic SDK](https://github.com/anthropics/anthropic-sdk-ruby))
> * Anthropic API key (Claude)
>
> ## Setting Up Your Environment
>
> First, create a new Ruby project:
>
> ```bash macOS/Linux theme={null}
> # Create project directory
> mkdir mcp-client
> cd mcp-client
>
> # Create a Gemfile
> bundle init
>
> # Add required dependencies
> bundle add anthropic dotenv mcp
>
> # Create our main file
> touch client.rb
> ```
>
> ```powershell Windows theme={null}
> # Create project directory
> mkdir mcp-client
> cd mcp-client
>
> # Create a Gemfile
> bundle init
>
> # Add required dependencies
> bundle add anthropic dotenv mcp
>
> # Create our main file
> new-item client.rb
> ```
>
> ## Setting Up Your API Key
>
> You'll need an Anthropic API key from the [Claude Console](https://platform.claude.com/keys/api-keys).
>
> Create a `.env` file to store it:
>
> ```bash theme={null}
> echo "ANTHROPIC_API_KEY=your-api-key-goes-here" > .env
> ```
>
> Add `.env` to your `.gitignore`:
>
> ```bash theme={null}
> echo ".env" >> .gitignore
> ```
>
> > [!WARNING]
> >
> > Make sure you keep your `ANTHROPIC_API_KEY` secure!
>
> ## Creating the Client
>
> ### Basic Client Structure
>
> First, let's add the `require` statements and create the basic client class:
>
> ```ruby theme={null}
> require "anthropic"
> require "dotenv/load"
> require "json"
> require "mcp"
>
> class MCPClient
>   ANTHROPIC_MODEL = "claude-haiku-5-5"
>   # The model thinks adaptively unless told otherwise, and max_tokens caps thinking
>   # plus the reply, so leave room for both.
>   MAX_TOKENS = 10000
>   MAX_TOOL_TURNS = 10
>
>   def initialize
>     @mcp_client = nil
>     @transport = nil
>     @anthropic_client = nil
>   end
>
>   # methods will go here
> end
> ```
>
> ### Server Connection Management
>
> Next, we'll implement the method to connect to an MCP server:
>
> ```ruby theme={null}
> def connect_to_server(server_script_path)
>   command = case File.extname(server_script_path)
>   when ".rb"
>     "ruby"
>   when ".py"
>     "python3"
>   when ".js"
>     "node"
>   else
>     raise ArgumentError, "Server script must be a .rb, .py, or .js file."
>   end
>
>   @transport = MCP::Client::Stdio.new(command: command, args: [server_script_path])
>   @mcp_client = MCP::Client.new(transport: @transport)
>   @mcp_client.connect
>
>   tool_names = @mcp_client.tools.map(&:name)
>   puts "\nConnected to server with tools: #{tool_names}"
> end
> ```
>
> ### Query Processing Logic
>
> Now let's add the core functionality for processing queries and handling tool calls. Each turn runs every tool Claude asks for, sends all of the results back in one message, and calls Claude again with the tools attached, until Claude answers without a tool call or `MAX_TOOL_TURNS` is reached:
>
> ```ruby theme={null}
> def process_query(query)
>   messages = [{ role: "user", content: query }]
>
>   available_tools = @mcp_client.tools.map do |tool|
>     { name: tool.name, description: tool.description, input_schema: tool.input_schema }
>   end
>
>   final_text = []
>
>   # Initial Claude API call with tools.
>   response = chat(messages, available_tools)
>
>   # Keep calling tools until Claude answers without one, up to a cap.
>   MAX_TOOL_TURNS.times do
>     tool_uses = []
>     response.content.each do |block|
>       case block
>       when Anthropic::Models::TextBlock
>         final_text << block.text
>       when Anthropic::Models::ToolUseBlock
>         tool_uses << block
>       end
>     end
>
>     return final_text.join("\n") if tool_uses.empty?
>
>     # Execute every tool call in this response and collect the results.
>     tool_results = tool_uses.map do |tool_use|
>       result = @mcp_client.call_tool(name: tool_use.name, arguments: tool_use.input)
>       final_text << "[Calling tool #{tool_use.name} with args #{tool_use.input.to_json}]"
>
>       is_error = result.dig("result", "isError") == true
>
>       # content is a list of blocks of different types; forward only the text ones.
>       tool_result_content = result.dig("result", "content")
>       result_text = if tool_result_content.is_a?(Array)
>         tool_result_content.filter_map { |content_item| content_item["text"] }.join("\n")
>       else
>         tool_result_content.to_s
>       end
>
>       { type: "tool_result", tool_use_id: tool_use.id, content: result_text, is_error: is_error }
>     end
>
>     # Append the assistant's response and all tool results, in one user
>     # message, to the history. Every tool_use needs a matching tool_result.
>     messages << { role: "assistant", content: assistant_content(response) }
>     messages << { role: "user", content: tool_results }
>
>     response = chat(messages, available_tools)
>   end
>
>   # The turn cap was hit. Keep the last response's text. If it asked for
>   # more tools, say they were not run.
>   response.content.each do |block|
>     final_text << block.text if block.is_a?(Anthropic::Models::TextBlock)
>   end
>   if response.content.any?(Anthropic::Models::ToolUseBlock)
>     final_text << "[Stopped after #{MAX_TOOL_TURNS} tool-use turns]"
>   end
>   final_text.join("\n")
> end
> ```
>
> ### Interactive Chat Interface
>
> Now we'll add the chat loop and cleanup functionality, followed by the private helpers that `process_query` relies on:
>
> ```ruby theme={null}
> def chat_loop
>   puts <<~MESSAGE
>     MCP Client Started!
>     Type your queries or 'quit' to exit.
>   MESSAGE
>
>   loop do
>     print "\nQuery: "
>     line = $stdin.gets
>     break if line.nil?
>
>     query = line.chomp.strip
>     break if query.downcase == "quit"
>     next if query.empty?
>
>     begin
>       response = process_query(query)
>       puts "\n#{response}"
>     rescue => e
>       puts "\nError: #{e.message}"
>     end
>   end
> end
>
> def cleanup
>   @transport&.close
> end
>
> private
>
> # Convert a response's content blocks back into request parameters. Thinking
> # blocks must go back unchanged, signature included, or the API rejects the
> # follow-up request.
> def assistant_content(response)
>   response.content.filter_map do |block|
>     case block
>     when Anthropic::Models::TextBlock
>       { type: "text", text: block.text }
>     when Anthropic::Models::ToolUseBlock
>       { type: "tool_use", id: block.id, name: block.name, input: block.input }
>     when Anthropic::Models::ThinkingBlock
>       { type: "thinking", thinking: block.thinking, signature: block.signature }
>     when Anthropic::Models::RedactedThinkingBlock
>       { type: "redacted_thinking", data: block.data }
>     end
>   end
> end
>
> # Tools are passed on every call so Claude can keep calling them across turns.
> def chat(messages, tools)
>   anthropic_client.messages.create(
>     model: ANTHROPIC_MODEL,
>     max_tokens: MAX_TOKENS,
>     messages: messages,
>     tools: tools
>   )
> end
>
> def anthropic_client
>   @anthropic_client ||= Anthropic::Client.new(api_key: ENV["ANTHROPIC_API_KEY"])
> end
> ```
>
> ### Main Entry Point
>
> Finally, we'll add the main execution logic:
>
> ```ruby theme={null}
> if ARGV.empty?
>   puts "Usage: ruby client.rb <path_to_server_script>"
>   exit 1
> end
>
> client = MCPClient.new
>
> begin
>   client.connect_to_server(ARGV[0])
>
>   api_key = ENV["ANTHROPIC_API_KEY"]
>   if api_key.nil? || api_key.empty?
>     puts <<~MESSAGE
>       No ANTHROPIC_API_KEY found. To query these tools with Claude, set your API key:
>         export ANTHROPIC_API_KEY=your-api-key-here
>     MESSAGE
>     exit
>   end
>
>   client.chat_loop
> rescue => e
>   puts "Error: #{e.message}"
>   exit 1
> ensure
>   client.cleanup
> end
> ```
>
> You can find the complete `client.rb` file [here](https://github.com/modelcontextprotocol/quickstart-resources/blob/main/mcp-client-ruby/client.rb).
>
> ## Key Components Explained
>
> ### 1. Client Initialization
>
> * The `MCPClient` class starts with `nil` for the MCP client, the transport, and the Anthropic client, and creates each one later
> * The Anthropic client is lazily initialized via the `anthropic_client` method
> * Uses `dotenv` to load environment variables from `.env`
>
> ### 2. Server Connection
>
> * Supports Ruby, Python, and Node.js servers
> * Uses `File.extname` to determine the server script type
> * Uses `MCP::Client::Stdio` for stdio transport
> * Initializes the MCP client and lists available tools
>
> ### 3. Query Processing
>
> * Maps MCP tools to Anthropic tool format (`name`, `description`, `input_schema`)
> * Matches on `Anthropic::Models::TextBlock` and `Anthropic::Models::ToolUseBlock` to separate text from tool calls
> * Loops up to `MAX_TOOL_TURNS` times, running every tool call in each response
> * Executes tool calls via `@mcp_client.call_tool`
> * Extracts tool result content with `result.dig("result", "content")` and the error flag with `result.dig("result", "isError")`
> * Sends all of a turn's `tool_result` blocks in a single user message, each with its `tool_use_id` and `is_error`
> * Replays the assistant turn with `assistant_content`, which round-trips thinking blocks with their signatures intact
> * Uses the `chat` helper, which passes `tools` and `MAX_TOKENS` on every API call
>
> ### 4. Interactive Interface
>
> * Provides a simple command-line interface
> * Handles user input and displays responses
> * Skips empty queries
> * Includes basic error handling
>
> ### 5. Resource Management
>
> * Closes the transport via `begin`...`ensure`
> * Handles errors with a top-level `rescue`
> * Checks that the API key is set after connecting to the server
>
> ## Running the Client
>
> To run your client with any MCP server:
>
> ```bash theme={null}
> bundle exec ruby client.rb path/to/server.rb # Ruby server
> bundle exec ruby client.rb path/to/server.py # Python server
> bundle exec ruby client.rb path/to/build/index.js # Node.js server
> ```
>
> > [!NOTE]
> >
> > If you're continuing [the weather tutorial from the server quickstart](https://github.com/modelcontextprotocol/quickstart-resources/tree/main/weather-server-ruby), your command might look something like this: `bundle exec ruby client.rb /path/to/weather-server-ruby/weather.rb`
>
> The client will:
>
> 1. Connect to the specified server
> 2. List available tools
> 3. Start an interactive chat session where you can:
>    * Enter queries
>    * See tool executions
>    * Get responses from Claude
>
> ## How It Works
>
> When you submit a query:
>
> 1. The client gets the list of available tools from the server
> 2. Your query is sent to Claude along with tool descriptions
> 3. Claude decides which tools (if any) to use
> 4. The client executes every requested tool call through the server
> 5. The assistant turn and all tool results are sent back to Claude, with the tools attached again
> 6. Steps 3 to 5 repeat until Claude answers without a tool call or `MAX_TOOL_TURNS` is reached
> 7. Claude provides a natural language response
> 8. The response is displayed to you
>
> ## Best practices
>
> 1. **Error Handling**
>    * Wrap tool calls in `begin`...`rescue` blocks
>    * Check `isError` on each tool result and forward it as `is_error` rather than expecting a failing tool to raise
>    * Provide meaningful error messages
>    * Gracefully handle connection issues
> 2. **Resource Management**
>    * Always close the transport when done
>    * Use `begin`...`ensure` for proper cleanup
>    * Cap tool-use turns with `MAX_TOOL_TURNS` so one query cannot loop indefinitely
>    * Handle server disconnections
> 3. **Security**
>    * Store API keys securely in `.env`
>    * Validate server responses
>    * Be cautious with tool permissions
> 4. **Tool Names**
>    * Tool names can be validated against the [format in the specification](/specification/2026-07-28/server/tools#tool-names)
>    * If a tool name conforms to the specified format, it should not fail validation by an MCP client
>
> ## Troubleshooting
>
> ### Server Path Issues
>
> * Double-check that the path to your server script is correct
> * Use the absolute path if the relative path isn't working
> * On Windows, use forward slashes (`/`) or escaped backslashes (`\\`) in the path
> * Verify that the server file has the correct extension (`.py` for Python, `.js` for Node.js, or `.rb` for Ruby)
>
> Example of correct path usage:
>
> ```bash theme={null}
> # Relative path
> bundle exec ruby client.rb ./server/weather.rb
>
> # Absolute path
> bundle exec ruby client.rb /Users/username/projects/mcp-server/weather.rb
>
> # Windows path (either format works)
> bundle exec ruby client.rb C:/projects/mcp-server/weather.rb
> bundle exec ruby client.rb C:\\projects\\mcp-server\\weather.rb
> ```
>
> ### Response Timing
>
> * The first response might take up to 30 seconds to return
> * This is normal and happens while:
>   * The server initializes
>   * Claude processes the query
>   * Tools run
> * Subsequent responses are typically faster
> * Don't interrupt the process during this initial waiting period
>
> ### Common Error Messages
>
> If you see:
>
> * `Failed to spawn server process`: Ensure the command (`ruby`, `python3`, `node`) is installed and on your `PATH`
> * `Server process has exited` or `Failed to write to server process`: Check your server path, and run the server command directly to see whether it starts
> * `Tool execution failed`: Verify the tool's required environment variables are set
> * `Anthropic::Errors::AuthenticationError`: Check that your `.env` file has a valid `ANTHROPIC_API_KEY`
> * `[Stopped after 10 tool-use turns]`: Claude kept asking for tools, so the client stopped at `MAX_TOOL_TURNS` and returned the text collected so far

> [tab] Rust
>
> [You can find the complete code for this tutorial here.](https://github.com/modelcontextprotocol/quickstart-resources/tree/main/mcp-client-rust)
>
> ## System Requirements
>
> Before starting, ensure your system meets these requirements:
>
> * [Rust and Cargo](https://www.rust-lang.org/tools/install) 1.88 or newer
> * Anthropic API key (Claude)
> * A Python, Node.js, or executable MCP server to connect to
>
> ## Setting Up Your Environment
>
> First, create a new Rust project:
>
> ```bash theme={null}
> cargo new mcp-client-rust
> cd mcp-client-rust
> ```
>
> Replace the contents of `Cargo.toml` with the following:
>
> ```toml Cargo.toml theme={null}
> [package]
> name = "mcp-client-rust"
> version = "0.1.0"
> edition = "2024"
>
> [dependencies]
> anyhow = "1.0.104"
> jsonschema = "0.59"
> # Only the client half of rmcp is needed, over a child-process stdio transport.
> rmcp = { version = "3.4", features = [
>     "client",
>     "transport-io",
>     "transport-child-process",
> ], default-features = false }
> # The Messages API is called directly, which keeps the provider's content
> # blocks verbatim. That matters for signed thinking blocks; see request_model.
> reqwest = { version = "0.13", features = ["json"] }
> serde = { version = "1.0", features = ["derive"] }
> serde_json = "1.0.151"
> tokio = { version = "1.53", features = ["full"] }
> dotenvy = "0.15.7"
> ```
>
> The [`rmcp`](https://github.com/modelcontextprotocol/rust-sdk) crate provides the Rust MCP SDK and the child-process stdio transport; only its client half is enabled. The client calls the [Messages API](https://docs.anthropic.com/en/api/messages) directly with [`reqwest`](https://docs.rs/reqwest), which keeps the content blocks of each reply verbatim. That matters when a reply contains a signed thinking block. The [`jsonschema`](https://docs.rs/jsonschema) crate validates structured tool results against the schema a tool declares.
>
> ## Setting Up Your API Key
>
> You'll need an Anthropic API key from the [Claude Console](https://platform.claude.com/keys/api-keys).
>
> Create a `.env` file to store it:
>
> ```bash theme={null}
> echo "ANTHROPIC_API_KEY=your-api-key-goes-here" > .env
> ```
>
> Add `.env` to your `.gitignore`:
>
> ```bash theme={null}
> echo ".env" >> .gitignore
> ```
>
> The client loads `.env` when the file exists. Exporting `ANTHROPIC_API_KEY` in the shell works as well.
>
> > [!WARNING]
> >
> > Make sure you keep your `ANTHROPIC_API_KEY` secure!
>
> ## Creating the Client
>
> Open `src/main.rs` and replace its contents as you work through the following sections.
>
> ### Imports and Client Structure
>
> First, add the imports and constants:
>
> ```rust theme={null}
> use anyhow::{Context, Result, bail};
> use jsonschema::Validator;
> use rmcp::model::{
>     CallToolRequestParams, CallToolResult, ClientCapabilities, ClientConfig, Implementation,
>     ProtocolVersion, Tool as McpTool,
> };
> use rmcp::service::{ClientLifecycleMode, ClientServiceExt, RoleClient, RunningService};
> use rmcp::transport::TokioChildProcess;
> use serde::{Deserialize, Serialize};
> use serde_json::{Value, json};
> use std::collections::HashMap;
> use std::time::Duration;
> use tokio::io::{self, AsyncBufReadExt, BufReader};
> use tokio::process::Command;
>
> const MODEL_ANTHROPIC: &str = "claude-haiku-5-5";
> /// The model may think before answering, and max_tokens caps thinking
> /// plus the reply, so leave room for both.
> const MAX_TOKENS: u32 = 10000;
> const MAX_TOOL_TURNS: usize = 10;
>
> const ANTHROPIC_API_BASE: &str = "https://api.anthropic.com";
> const ANTHROPIC_VERSION: &str = "2023-06-01";
> const REQUEST_TIMEOUT: Duration = Duration::from_secs(120);
> ```
>
> `MAX_TOKENS` caps the thinking and the reply together. `MAX_TOOL_TURNS` bounds how many rounds of tool calls one query may take. `REQUEST_TIMEOUT` applies to each request sent to the Messages API.
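>
> Together, the last two constants bound how long one query can wait on the model. The standalone sketch below is not part of `src/main.rs`, and `worst_case_model_wait` is a hypothetical helper. It assumes one initial request plus one follow-up request per tool round, and it ignores time spent running tools on the MCP server:
>
> ```rust theme={null}
> use std::time::Duration;
>
> /// Hypothetical helper: upper bound on the time one query spends waiting on
> /// the Messages API. Tool execution time is not included.
> fn worst_case_model_wait(max_tool_turns: u32, request_timeout: Duration) -> Duration {
>     // Assumption: one initial request, plus one follow-up per tool round.
>     request_timeout * (max_tool_turns + 1)
> }
> ```
>
> With 10 tool turns and a 120-second timeout, that is 11 requests and at most 1,320 seconds (22 minutes).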
>
> Next, add the types for the Messages API and the client structure:
>
> ```rust theme={null}
> /// One turn of the conversation, as the Messages API takes it.
> ///
> /// `content` is a list of raw blocks rather than typed ones on purpose. An
> /// assistant turn is fed straight back on the next request, and Claude requires
> /// the blocks it sent to return unchanged -- a thinking block's `signature`
> /// included. Reserialising through a narrower type would drop whatever it does
> /// not model.
> #[derive(Serialize, Clone)]
> struct Message {
>     role: &'static str,
>     content: Vec<Value>,
> }
>
> impl Message {
>     fn user(content: Vec<Value>) -> Self {
>         Message {
>             role: "user",
>             content,
>         }
>     }
>
>     fn assistant(content: Vec<Value>) -> Self {
>         Message {
>             role: "assistant",
>             content,
>         }
>     }
> }
>
> /// A tool as the Messages API declares it, converted from an MCP tool.
> #[derive(Serialize, Clone)]
> struct ToolDefinition {
>     name: String,
>     #[serde(skip_serializing_if = "Option::is_none")]
>     description: Option<String>,
>     input_schema: Value,
> }
>
> #[derive(Serialize)]
> struct MessagesRequest<'a> {
>     model: &'a str,
>     max_tokens: u32,
>     messages: &'a [Message],
>     tools: &'a [ToolDefinition],
> }
>
> #[derive(Deserialize)]
> struct MessagesResponse {
>     content: Vec<Value>,
> }
>
> /// The `type` of a content block, when it has one.
> fn block_type(block: &Value) -> &str {
>     block
>         .get("type")
>         .and_then(Value::as_str)
>         .unwrap_or_default()
> }
>
> struct MCPClient {
>     http: reqwest::Client,
>     session: Option<RunningService<RoleClient, ClientConfig>>,
>     tools: Vec<ToolDefinition>,
>     /// Compiled `outputSchema` per tool name. rmcp does not validate results,
>     /// so this client does it with the `jsonschema` crate.
>     output_schemas: HashMap<String, Validator>,
> }
> ```
>
> `Message` holds the content blocks of one turn as raw `serde_json::Value`s. An assistant turn goes back to the API unchanged on the next request, with any thinking block and its `signature` intact. `ToolDefinition` is a tool as the Messages API declares it. `MCPClient` keeps the HTTP client, the active MCP session, the tools in Messages API form, and one compiled validator per tool that declares an `outputSchema`.
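>
> To see why raw blocks matter, here is a minimal standalone sketch that is not part of `src/main.rs`. It assumes a string map as a stand-in for `serde_json::Value`, and `NarrowBlock`, `round_trip_narrow`, and `round_trip_raw` are hypothetical names:
>
> ```rust theme={null}
> use std::collections::BTreeMap;
>
> /// Assumption: a string map stands in for a raw JSON content block.
> type RawBlock = BTreeMap<String, String>;
>
> /// Hypothetical typed block that does not model `signature`.
> struct NarrowBlock {
>     kind: String,
>     thinking: String,
> }
>
> /// Parses into the narrow type and writes it back; unmodeled fields are lost.
> fn round_trip_narrow(raw: &RawBlock) -> RawBlock {
>     let narrow = NarrowBlock {
>         kind: raw.get("type").cloned().unwrap_or_default(),
>         thinking: raw.get("thinking").cloned().unwrap_or_default(),
>     };
>     RawBlock::from([
>         ("type".to_string(), narrow.kind),
>         ("thinking".to_string(), narrow.thinking),
>     ])
> }
>
> /// Keeps the block as it arrived, so every field survives.
> fn round_trip_raw(raw: &RawBlock) -> RawBlock {
>     raw.clone()
> }
> ```
>
> Given a block with `type`, `thinking`, and `signature` fields, `round_trip_narrow` silently drops `signature`, while `round_trip_raw` returns an identical block.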
>
> ### Client Initialization
>
> Next, open the `impl MCPClient` block with the constructor. The methods in the following sections go inside this block, which closes after `cleanup`:
>
> ```rust theme={null}
> impl MCPClient {
>     fn new() -> Result<Self> {
>         Ok(MCPClient {
>             http: reqwest::Client::builder()
>                 .timeout(REQUEST_TIMEOUT)
>                 .build()
>                 .context("Failed to build HTTP client")?,
>             session: None,
>             tools: Vec::new(),
>             output_schemas: HashMap::new(),
>         })
>     }
> ```
>
> `new` builds a `reqwest::Client` with the request timeout. The API key is read later, when a request is sent, so connecting to a server and listing its tools works without one.
>
> ### Validating Structured Tool Output
>
> Add this method inside the `impl MCPClient` block:
>
> ```rust theme={null}
>     /// Check a result against its tool's declared `outputSchema`. Error results
>     /// are exempt: they carry a message, not data.
>     fn validate_tool_output(&self, name: &str, result: &CallToolResult) -> Result<()> {
>         let Some(validator) = self.output_schemas.get(name) else {
>             return Ok(());
>         };
>         if result.is_error.unwrap_or(false) {
>             return Ok(());
>         }
>         let Some(structured) = &result.structured_content else {
>             bail!("Tool {name} declares an output schema but returned no structured content");
>         };
>         if let Err(error) = validator.validate(structured) {
>             bail!("Structured content from tool {name} does not match its output schema: {error}");
>         }
>         Ok(())
>     }
> ```
>
> A tool may declare an `outputSchema`, and the specification asks clients to validate `structuredContent` against it. rmcp does not do this, so the client keeps a compiled `jsonschema::Validator` per tool and checks each successful result. A result with `is_error` set carries a message, so it is exempt. A tool that declares a schema and returns no structured content is reported as an error.
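>
> These rules can be read as a small decision table. The standalone sketch below is not part of `src/main.rs`. It assumes a plain function in place of a compiled `Validator` and JSON text in place of `structuredContent`; `Outcome`, `classify`, and `looks_like_array` are hypothetical names:
>
> ```rust theme={null}
> /// Hypothetical outcomes of checking one tool result.
> #[derive(Debug, PartialEq)]
> enum Outcome {
>     Skipped,
>     Valid,
>     MissingContent,
>     SchemaMismatch,
> }
>
> /// Toy stand-in for a schema whose root is an array; not real validation.
> fn looks_like_array(json: &str) -> bool {
>     json.trim_start().starts_with('[')
> }
>
> fn classify(
>     validator: Option<fn(&str) -> bool>,
>     is_error: bool,
>     structured: Option<&str>,
> ) -> Outcome {
>     match (validator, is_error, structured) {
>         // No declared schema, or an error result: nothing to check.
>         (None, _, _) | (_, true, _) => Outcome::Skipped,
>         // A schema was declared, but the tool returned no structured content.
>         (Some(_), false, None) => Outcome::MissingContent,
>         (Some(check), false, Some(data)) if check(data) => Outcome::Valid,
>         (Some(_), false, Some(_)) => Outcome::SchemaMismatch,
>     }
> }
> ```
>
> `Skipped` and `Valid` correspond to the `Ok(())` paths of `validate_tool_output`, and the other two outcomes correspond to its `bail!` calls.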
>
> ### Server Connection Management
>
> Add this method inside the `impl MCPClient` block:
>
> ```rust theme={null}
>     async fn connect_to_server(&mut self, server_args: &[String]) -> Result<()> {
>         if self.session.is_some() {
>             bail!("Client is already connected to a server");
>         }
>
>         let mut command = Command::new(&server_args[0]);
>         command.args(&server_args[1..]);
>
>         let process = TokioChildProcess::new(command)
>             .with_context(|| format!("Failed to spawn server process for {:?}", server_args))?;
>
>         // Without a ClientConfig the client would report rmcp's own crate name
>         // and version rather than its own.
>         let config = ClientConfig::new(
>             ClientCapabilities::default(),
>             Implementation::new("mcp-client-rust", "1.0.0"),
>         );
>
>         // `Auto` probes server/discover and falls back to the 2025-11-25
>         // initialize handshake, matching the Python and TypeScript clients.
>         // `serve` alone would only ever do the legacy handshake, under which a
>         // server cannot offer this era's features -- an array-rooted
>         // `outputSchema`, for one, which get_alerts uses.
>         let session = config
>             .serve_with_lifecycle(
>                 process,
>                 ClientLifecycleMode::Auto {
>                     preferred_versions: vec![ProtocolVersion::V_2026_07_28],
>                     legacy_version: Some(ProtocolVersion::V_2025_11_25),
>                 },
>             )
>             .await?;
>
>         let rmcp_tools = session
>             .list_all_tools()
>             .await
>             .context("Unable to list tools from server")?;
>
>         let tool_names: Vec<String> = rmcp_tools
>             .iter()
>             .map(|tool| tool.name.to_string())
>             .collect();
>
>         let protocol_version = session
>             .peer_info()
>             .map(|info| info.protocol_version.to_string())
>             .unwrap_or_else(|| "unknown".to_string());
>         println!("Connected over protocol {protocol_version} with tools: {tool_names:?}");
>
>         // An outputSchema may describe any root type, such as an array, not just an object.
>         for tool in &rmcp_tools {
>             let Some(schema) = &tool.output_schema else {
>                 continue;
>             };
>             let schema = Value::Object(schema.as_ref().clone());
>             let validator = Validator::new(&schema).with_context(|| {
>                 format!("Failed to compile output schema of tool {}", tool.name)
>             })?;
>             self.output_schemas.insert(tool.name.to_string(), validator);
>         }
>
>         self.tools = convert_tools(&rmcp_tools);
>         self.session = Some(session);
>         Ok(())
>     }
> ```
>
> This method:
>
> 1. Starts the server as a child process using the command and arguments supplied on the command line
> 2. Names the client `mcp-client-rust` through a `ClientConfig`
> 3. Negotiates the protocol with `serve_with_lifecycle` and `ClientLifecycleMode::Auto`, which probes `server/discover` for `2026-07-28` and falls back to the `2025-11-25` `initialize` handshake
> 4. Lists all tools advertised by the server and prints the negotiated protocol version with the tool names
> 5. Compiles a validator from each tool's `outputSchema`
> 6. Converts the tools into the form used in model requests
>
> rmcp's `serve` method alone performs only the legacy handshake. The `Auto` mode makes the features of the current revision reachable, including an `outputSchema` whose root is an array.
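>
> As a rough mental model of the probe-then-fall-back behavior, consider the standalone sketch below. It is not rmcp's implementation: `Handshake` and `choose_handshake` are hypothetical, and it falls back only when the probe returns a non-modern error or is not answered, as the stdio transport specification describes.
>
> ```rust theme={null}
> /// Hypothetical result of protocol negotiation.
> #[derive(Debug, PartialEq)]
> enum Handshake<'a> {
>     Discovered(&'a str),
>     LegacyInitialize(&'a str),
>     NoSharedVersion,
> }
>
> /// `discovered` holds the versions a modern server advertises in a
> /// `DiscoverResult` or an `UnsupportedProtocolVersionError`. It is None when
> /// the `server/discover` probe returns any other error or is not answered.
> fn choose_handshake<'a>(
>     discovered: Option<&[&str]>,
>     preferred: &[&'a str],
>     legacy: &'a str,
> ) -> Handshake<'a> {
>     // A legacy server uses the legacy `initialize` handshake.
>     let Some(offered) = discovered else {
>         return Handshake::LegacyInitialize(legacy);
>     };
>     // Pick the first preferred version that the server also offers.
>     let shared = preferred
>         .iter()
>         .copied()
>         .find(|version| offered.iter().any(|o| o == version));
>     match shared {
>         Some(version) => Handshake::Discovered(version),
>         // The server is modern, so do not fall back to `initialize`.
>         None => Handshake::NoSharedVersion,
>     }
> }
> ```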
>
> ### Query Processing Logic
>
> Now add the core query-processing method inside `impl MCPClient`:
>
> ```rust theme={null}
>     async fn process_query(&mut self, query: &str) -> Result<String> {
>         let session = self
>             .session
>             .as_ref()
>             .context("Client is not connected to any server")?;
>
>         let mut messages = vec![Message::user(vec![json!({"type": "text", "text": query})])];
>         let mut final_text = Vec::new();
>
>         // Initial Claude API call with tools
>         let mut content = self.request_model(&messages).await?;
>
>         // Keep calling tools until Claude answers without one, up to a cap.
>         for _ in 0..MAX_TOOL_TURNS {
>             let mut tool_uses = Vec::new();
>             for block in &content {
>                 match block_type(block) {
>                     "text" => {
>                         if let Some(text) = block.get("text").and_then(Value::as_str) {
>                             final_text.push(text.to_string());
>                         }
>                     }
>                     "tool_use" => tool_uses.push(block.clone()),
>                     _ => {}
>                 }
>             }
>
>             if tool_uses.is_empty() {
>                 return Ok(final_text.join("\n"));
>             }
>
>             // Execute every tool call in this response and collect the results
>             let mut tool_results = Vec::new();
>             for tool_use in &tool_uses {
>                 let name = tool_use
>                     .get("name")
>                     .and_then(Value::as_str)
>                     .context("tool_use block has no name")?;
>                 let id = tool_use
>                     .get("id")
>                     .and_then(Value::as_str)
>                     .context("tool_use block has no id")?;
>                 let input = tool_use.get("input").cloned().unwrap_or(json!({}));
>
>                 // Add information about the tool call to final text
>                 final_text.push(format!("[Calling tool {name} with args {input}]"));
>
>                 // Query the MCP server
>                 let mut params = CallToolRequestParams::new(name.to_string());
>                 if let Some(arguments) = input.as_object().cloned() {
>                     params = params.with_arguments(arguments);
>                 }
>                 let tool_result = match session.call_tool(params).await {
>                     Ok(result) => result,
>                     // A rejected call is the model's mistake to correct, so it
>                     // goes back as a failed tool_result rather than ending the
>                     // query. Every tool_use still needs a matching result.
>                     Err(error) => {
>                         final_text.push(format!("[{name} failed: {error}]"));
>                         tool_results.push(json!({
>                             "type": "tool_result",
>                             "tool_use_id": id,
>                             "content": format!("Tool call {name} failed: {error}"),
>                             "is_error": true,
>                         }));
>                         continue;
>                     }
>                 };
>
>                 self.validate_tool_output(name, &tool_result)?;
>
>                 // structured_content is data the application can use directly.
>                 if let Some(Value::Array(items)) = &tool_result.structured_content {
>                     final_text.push(format!("[{name} returned {} items]", items.len()));
>                 }
>
>                 // content is a list of block types; forward only the text ones.
>                 let mut payload = tool_result
>                     .content
>                     .iter()
>                     .filter_map(|block| block.as_text().map(|text| text.text.as_str()))
>                     .collect::<Vec<_>>()
>                     .join("\n");
>
>                 // A structured result SHOULD also carry serialized JSON in a text
>                 // block, but only SHOULD, so fall back to serializing it rather
>                 // than sending the model an empty result.
>                 if payload.is_empty() {
>                     if let Some(structured) = &tool_result.structured_content {
>                         payload = structured.to_string();
>                     }
>                 }
>
>                 tool_results.push(json!({
>                     "type": "tool_result",
>                     "tool_use_id": id,
>                     "content": payload,
>                     "is_error": tool_result.is_error.unwrap_or(false),
>                 }));
>             }
>
>             // Append the assistant's response and all tool results, in one user
>             // message, to the history. Every tool_use needs a matching
>             // tool_result, and the assistant's blocks go back as they arrived.
>             messages.push(Message::assistant(content));
>             messages.push(Message::user(tool_results));
>
>             content = self.request_model(&messages).await?;
>         }
>
>         // The turn cap was hit. Keep the last response's text. If it asked for
>         // more tools, say they were not run.
>         let mut wants_tools = false;
>         for block in &content {
>             match block_type(block) {
>                 "text" => {
>                     if let Some(text) = block.get("text").and_then(Value::as_str) {
>                         final_text.push(text.to_string());
>                     }
>                 }
>                 "tool_use" => wants_tools = true,
>                 _ => {}
>             }
>         }
>         if wants_tools {
>             final_text.push(format!("[Stopped after {MAX_TOOL_TURNS} tool-use turns]"));
>         }
>
>         Ok(final_text.join("\n"))
>     }
> ```
>
> The method sends the user's query to Claude with the server's tools and then loops. Each pass collects the text blocks of the reply and gathers its `tool_use` blocks. When a reply contains no tool use, the collected text is returned.
>
> Otherwise, the client calls each requested tool through the MCP session and builds one `tool_result` block per `tool_use`. A call the server rejects goes back with `is_error` set, so Claude can read the message and try something else. A successful result is checked against its output schema, and a validation failure ends the query with an error. The result's text blocks are joined and forwarded to Claude; when they yield no text, the serialized `structured_content` is sent in their place. When `structured_content` is an array, the client adds the item count to the output as an example of using structured data directly.
>
> The assistant's blocks are then appended to the history exactly as they arrived, followed by one user message holding all tool results, and the next request is sent. The loop stops after `MAX_TOOL_TURNS` rounds. At that point the last reply's text is kept, and a note is added if Claude asked for more tools.
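>
> With the networking removed, the control flow reduces to the standalone sketch below, which is not part of `src/main.rs`. It assumes a closure in place of `request_model` and records tool calls instead of running them; `Block`, `split_reply`, and `run_tool_loop` are hypothetical names:
>
> ```rust theme={null}
> /// Hypothetical simplified content block.
> enum Block {
>     Text(String),
>     ToolUse(String),
> }
>
> /// Appends text blocks to `text` and returns the requested tool names.
> fn split_reply(reply: Vec<Block>, text: &mut Vec<String>) -> Vec<String> {
>     let mut tools = Vec::new();
>     for block in reply {
>         match block {
>             Block::Text(t) => text.push(t),
>             Block::ToolUse(name) => tools.push(name),
>         }
>     }
>     tools
> }
>
> /// Assumption: `model` receives the number of tool rounds completed so far.
> fn run_tool_loop(mut model: impl FnMut(usize) -> Vec<Block>, max_turns: usize) -> String {
>     let mut text = Vec::new();
>     let mut reply = model(0);
>     for round in 1..=max_turns {
>         let tools = split_reply(reply, &mut text);
>         if tools.is_empty() {
>             return text.join("\n");
>         }
>         // A real client would run each tool here; this sketch only records it.
>         for name in tools {
>             text.push(format!("[Calling tool {name}]"));
>         }
>         reply = model(round);
>     }
>     // Cap reached: keep the last text and note any tool calls left unrun.
>     if !split_reply(reply, &mut text).is_empty() {
>         text.push(format!("[Stopped after {max_turns} tool-use turns]"));
>     }
>     text.join("\n")
> }
> ```
>
> The final check sits outside the loop because the reply to the last round still needs to be read, even though its tool calls are never run.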
>
> ### Sending Model Requests
>
> Add this helper method inside `impl MCPClient`:
>
> ```rust theme={null}
>     /// Call Claude with the current history and return the content blocks of
>     /// its reply, untouched. Tools are passed on every call so Claude can keep
>     /// calling them across turns.
>     async fn request_model(&self, messages: &[Message]) -> Result<Vec<Value>> {
>         let api_key = std::env::var("ANTHROPIC_API_KEY").context("ANTHROPIC_API_KEY is not set")?;
>         // The base URL is configurable so the client can point at a local stand-in.
>         let base_url =
>             std::env::var("ANTHROPIC_BASE_URL").unwrap_or_else(|_| ANTHROPIC_API_BASE.to_string());
>
>         let request = MessagesRequest {
>             model: MODEL_ANTHROPIC,
>             max_tokens: MAX_TOKENS,
>             messages,
>             tools: &self.tools,
>         };
>
>         let response = self
>             .http
>             .post(format!("{}/v1/messages", base_url.trim_end_matches('/')))
>             .header("x-api-key", api_key)
>             .header("anthropic-version", ANTHROPIC_VERSION)
>             .json(&request)
>             .send()
>             .await
>             .context("Anthropic request failed")?;
>
>         let status = response.status();
>         let body = response
>             .text()
>             .await
>             .context("Unable to read the Anthropic response")?;
>         if !status.is_success() {
>             bail!("Anthropic request failed with {status}: {body}");
>         }
>
>         let parsed: MessagesResponse =
>             serde_json::from_str(&body).context("Unable to parse the Anthropic response")?;
>         Ok(parsed.content)
>     }
> ```
>
> `request_model` reads `ANTHROPIC_API_KEY` on each call and posts the history to `/v1/messages` with the `x-api-key` and `anthropic-version` headers. Setting `ANTHROPIC_BASE_URL` overrides the base URL, so you can point the client at a local stand-in. Tools are sent on every request so Claude can keep calling them across turns. A non-success status becomes an error that includes the response body. The reply's content blocks are returned untouched.
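>
> The URL handling can be isolated as in this minimal standalone sketch, where `messages_url` is a hypothetical helper and the override is passed in rather than read from the environment:
>
> ```rust theme={null}
> const ANTHROPIC_API_BASE: &str = "https://api.anthropic.com";
>
> /// Hypothetical helper: builds the Messages API URL from an optional override.
> fn messages_url(base_override: Option<&str>) -> String {
>     let base = base_override.unwrap_or(ANTHROPIC_API_BASE);
>     // Trim trailing slashes so the joined path never contains "//v1".
>     format!("{}/v1/messages", base.trim_end_matches('/'))
> }
> ```
>
> For an example local address such as `http://localhost:8080/`, the result is `http://localhost:8080/v1/messages`.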
>
> ### Interactive Chat Interface
>
> Add the interactive terminal loop inside `impl MCPClient`:
>
> ```rust theme={null}
>     async fn chat_loop(&mut self) -> Result<()> {
>         println!("\nMCP Client Started!");
>         println!("Type your queries or 'quit' to exit.");
>
>         let mut stdin = BufReader::new(io::stdin());
>         let mut input = String::new();
>
>         loop {
>             print!("\nQuery: ");
>             std::io::Write::flush(&mut std::io::stdout())?;
>
>             input.clear();
>             if stdin.read_line(&mut input).await? == 0 {
>                 break; // EOF
>             }
>
>             let query = input.trim();
>             if query.eq_ignore_ascii_case("quit") {
>                 break;
>             }
>             if query.is_empty() {
>                 continue;
>             }
>
>             match self.process_query(query).await {
>                 Ok(response) => println!("\n{}", response),
>                 Err(err) => println!("\nError: {:#}", err),
>             }
>         }
>
>         Ok(())
>     }
> ```
>
> The loop accepts queries until the user types `quit` or closes standard input, and it skips blank lines. Query errors are printed without terminating the client. The `{:#}` format prints the whole `anyhow` context chain on one line.
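>
> To show what a one-line context chain looks like, the standalone sketch below walks an error's `source` chain using only the standard library. It approximates the `{:#}` output and is not `anyhow`'s own code; `Wrapped` and `one_line_chain` are hypothetical names:
>
> ```rust theme={null}
> use std::error::Error;
> use std::fmt;
>
> /// Hypothetical error that adds a context message to an underlying cause.
> #[derive(Debug)]
> struct Wrapped {
>     context: &'static str,
>     cause: Box<dyn Error>,
> }
>
> impl fmt::Display for Wrapped {
>     fn fmt(&self, f: &mut fmt::Formatter<'_>) -> fmt::Result {
>         // Plain Display shows only the outermost message.
>         write!(f, "{}", self.context)
>     }
> }
>
> impl Error for Wrapped {
>     fn source(&self) -> Option<&(dyn Error + 'static)> {
>         Some(&*self.cause)
>     }
> }
>
> /// Joins an error and all of its causes, outermost first.
> fn one_line_chain(err: &dyn Error) -> String {
>     let mut parts = vec![err.to_string()];
>     let mut next = err.source();
>     while let Some(cause) = next {
>         parts.push(cause.to_string());
>         next = cause.source();
>     }
>     parts.join(": ")
> }
> ```
>
> Wrapping an illustrative `connection refused` cause in the context `Anthropic request failed` yields `Anthropic request failed: connection refused`, while plain `{}` would show only the context.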
>
> ### Cleanup
>
> Add this method inside `impl MCPClient` to stop the MCP session and child process. The closing brace ends the `impl MCPClient` block:
>
> ```rust theme={null}
>     async fn cleanup(&mut self) -> Result<()> {
>         if let Some(session) = self.session.take() {
>             let _ = session.cancel().await;
>         }
>         Ok(())
>     }
> }
> ```
>
> ### Main Entry Point
>
> Next, add the asynchronous entry point outside the `impl MCPClient` block:
>
> ```rust theme={null}
> #[tokio::main]
> async fn main() -> Result<()> {
>     // .env is optional; the key may come from the environment instead.
>     let _ = dotenvy::dotenv();
>
>     let mut args = std::env::args();
>     let _ = args.next();
>     let server_args: Vec<String> = args.collect();
>
>     if server_args.is_empty() {
>         eprintln!("Usage: cargo run -- <server_script_or_binary> [args...]");
>         std::process::exit(1);
>     }
>
>     let mut client = MCPClient::new()?;
>
>     let result = async {
>         client.connect_to_server(&server_args).await?;
>
>         // Connecting and listing tools needs no credentials; querying them
>         // does. Matching the Python and TypeScript clients, report and exit
>         // rather than failing, so the connection itself can be exercised
>         // without a key.
>         // Empty counts as unset, as it does in the other clients: `KEY= cmd`
>         // is how the smoke test forces this path.
>         if std::env::var("ANTHROPIC_API_KEY").map_or(true, |key| key.is_empty()) {
>             println!(
>                 "\nNo ANTHROPIC_API_KEY found. To query these tools with Claude, set your API key:"
>             );
>             println!("  export ANTHROPIC_API_KEY=your-api-key-here");
>             return Ok(());
>         }
>
>         client.chat_loop().await
>     }
>     .await;
>
>     let cleanup_result = client.cleanup().await;
>
>     result?;
>     cleanup_result?;
>
>     Ok(())
> }
> ```
>
> The entry point loads `.env` when the file exists, treats every command-line argument after the program name as the server command, connects the client, and runs cleanup before exiting, even when connecting or chatting fails. When `ANTHROPIC_API_KEY` is unset or empty, the client lists the server's tools, prints how to set the key, and exits. This lets you test the MCP connection without credentials.
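>
> The cleanup guarantee comes from storing the result instead of returning early with `?`. A minimal synchronous sketch of the same pattern follows; `run_then_cleanup` is a hypothetical helper and is not part of `src/main.rs`:
>
> ```rust theme={null}
> /// Hypothetical helper: runs `cleanup` whether `work` returns Ok or Err.
> fn run_then_cleanup<E>(
>     work: impl FnOnce() -> Result<(), E>,
>     cleanup: impl FnOnce() -> Result<(), E>,
> ) -> Result<(), E> {
>     // Hold the result so an error does not skip the cleanup step.
>     let result = work();
>     let cleanup_result = cleanup();
>     // Report the work error first; it is usually the more useful one.
>     result?;
>     cleanup_result
> }
> ```
>
> This pattern covers returned errors only; a panic inside `work` would still skip `cleanup`.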
>
> ### Describing Tools to the Model
>
> Finally, add this function outside the `impl MCPClient` block:
>
> ```rust theme={null}
> fn convert_tools(tools: &[McpTool]) -> Vec<ToolDefinition> {
>     tools
>         .iter()
>         .map(|tool| ToolDefinition {
>             name: tool.name.to_string(),
>             description: tool.description.as_deref().map(str::to_string),
>             input_schema: Value::Object(tool.input_schema.as_ref().clone()),
>         })
>         .collect()
> }
> ```
>
> MCP and the Messages API describe tools with the same information in different Rust types. `convert_tools` copies each MCP tool's name, description, and input schema into a `ToolDefinition`, which serializes to the shape the `tools` parameter expects. The description is omitted when a tool has none.
>
> ### Verify the Complete File
>
> Before running the client, confirm the items in `src/main.rs` are placed at the correct scope:
>
> * `new`, `validate_tool_output`, `connect_to_server`, `process_query`, `request_model`, `chat_loop`, and `cleanup` are methods inside the single `impl MCPClient` block, which opens in Client Initialization and closes after `cleanup`.
> * `user` and `assistant` are methods inside the `impl Message` block.
> * `block_type`, `main`, and `convert_tools` are functions outside both `impl` blocks.
>
> Rust does not require these items to appear in a particular order, but methods and free functions must be placed in the correct scope. Compare your file with the [complete `src/main.rs` example](https://github.com/modelcontextprotocol/quickstart-resources/blob/main/mcp-client-rust/src/main.rs), then check its formatting and confirm that it compiles:
>
> ```bash theme={null}
> cargo fmt --check
> cargo check
> ```
>
> ## Running the Client
>
> Use `cargo run --` followed by the command you would normally use to start the MCP server:
>
> ```bash theme={null}
> # Python server
> cargo run -- python path/to/server.py
>
> # Node.js server
> cargo run -- node path/to/build/index.js
>
> # Executable server
> cargo run -- path/to/server-binary
> ```
>
> Running bare `cargo run` without a server command prints the usage message and exits.
>
> > [!NOTE]
> >
> > If you're continuing [the weather tutorial from the server quickstart](https://github.com/modelcontextprotocol/quickstart-resources/tree/main/weather-server-rust), build the server first and then run a command similar to: `cargo run -- ../weather-server-rust/target/debug/weather`
>
> The client will:
>
> 1. Start and connect to the specified MCP server
> 2. Print the negotiated protocol version and the tools available from that server
> 3. Start an interactive chat session where you can:
>    * Enter queries
>    * See tool executions
>    * Get responses from Claude
>
> Connecting to the weather server prints a line like:
>
> ```text theme={null}
> Connected over protocol 2026-07-28 with tools: ["get_alerts", "get_forecast"]
> ```
>
> Without an `ANTHROPIC_API_KEY`, the client stops after this line and prints how to set the key.
>
> ## How It Works
>
> When the user submits a query:
>
> 1. The client sends the query and the server's tool definitions to Claude
> 2. Claude decides which tools, if any, to use
> 3. The client executes every requested tool through the MCP session and validates structured results against their output schemas
> 4. Tool results, including failures marked with `is_error`, are sent back to Claude together with Claude's own blocks, unchanged
> 5. Steps 2 through 4 repeat until Claude answers without a tool call or `MAX_TOOL_TURNS` is reached
> 6. The collected text is displayed in the terminal
>
> ## Best Practices
>
> 1. **Error Handling**
>    * Add context to errors at process, MCP, and model API boundaries
>    * Send a rejected tool call back to Claude as a `tool_result` with `is_error` set, so every `tool_use` gets an answer
>    * Report individual query errors without terminating the interactive session
> 2. **Conversation History**
>    * Feed assistant blocks back exactly as they arrived, thinking blocks and their signatures included
>    * Pass the tool list on every request so Claude can keep calling tools across turns
>    * Cap the number of tool turns per query
> 3. **Resource Management**
>    * Always cancel the MCP session during cleanup
>    * Ensure cleanup runs even when connection or chat-loop operations fail
>    * Avoid starting a second server while a session is active
> 4. **Security**
>    * Store API keys securely in `.env` or the environment
>    * Validate structured tool results against their declared output schemas
>    * Connect only to trusted servers and executable commands
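>
> The rule that every `tool_use` gets an answer is easy to check before sending a request. This is a minimal standalone sketch, assuming the block IDs have already been extracted; `unanswered_tool_uses` is a hypothetical helper:
>
> ```rust theme={null}
> use std::collections::HashSet;
>
> /// Hypothetical helper: returns the `tool_use` IDs that have no matching
> /// `tool_result`, in their original order.
> fn unanswered_tool_uses<'a>(
>     tool_use_ids: &[&'a str],
>     tool_result_ids: &[&str],
> ) -> Vec<&'a str> {
>     let answered: HashSet<&str> = tool_result_ids.iter().copied().collect();
>     tool_use_ids
>         .iter()
>         .copied()
>         .filter(|id| !answered.contains(*id))
>         .collect()
> }
> ```
>
> An empty return value means every requested tool call has a result, whether it succeeded or was marked with `is_error`.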
>
> ## Troubleshooting
>
> ### Server Command Issues
>
> The arguments after `cargo run --` must form a complete command. Interpreted server scripts need their runtime:
>
> ```bash theme={null}
> # Correct
> cargo run -- python ./server/weather.py
> cargo run -- node ./server/build/index.js
>
> # Incorrect: a Python script is not necessarily executable by itself
> cargo run -- ./server/weather.py
> ```
>
> If a command cannot be found, use its absolute path or verify it is available in your `PATH`.
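>
> The client passes the arguments through unchanged. If you prefer to accept a bare script path, one option is to prepend the runtime based on the file extension. The sketch below is an optional extension: `with_runtime` is a hypothetical helper, and it assumes `python` and `node` are the right commands on your `PATH`.
>
> ```rust theme={null}
> use std::path::Path;
>
> /// Hypothetical helper: prepends an interpreter when the first argument is a
> /// `.py` or `.js` script, and leaves any other command unchanged.
> fn with_runtime(args: &[String]) -> Vec<String> {
>     let runtime = args
>         .first()
>         .and_then(|first| Path::new(first).extension())
>         .and_then(|ext| ext.to_str())
>         .and_then(|ext| match ext {
>             // Assumption: these runtime names exist on the PATH.
>             "py" => Some("python"),
>             "js" => Some("node"),
>             _ => None,
>         });
>     runtime
>         .map(String::from)
>         .into_iter()
>         .chain(args.iter().cloned())
>         .collect()
> }
> ```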
>
> ### Environment File Issues
>
> The `.env` file is optional. The client reads `ANTHROPIC_API_KEY` from the environment, and `.env` only fills in variables that are not already set. When the key is unset or empty, the client connects, prints the server's tools, and exits with instructions for setting the key. Either export the key or, in the directory where you run the client, create a `.env` file containing:
>
> ```text theme={null}
> ANTHROPIC_API_KEY=your-api-key-goes-here
> ```
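>
> The "unset or empty" check in `main` can be tried in isolation. In this minimal standalone sketch, `key_is_missing` is a hypothetical helper that takes the result of `std::env::var`:
>
> ```rust theme={null}
> use std::env::VarError;
>
> /// Hypothetical helper: true when the lookup failed or the value is empty.
> fn key_is_missing(lookup: Result<String, VarError>) -> bool {
>     // Any lookup error (unset or not valid Unicode) counts as missing.
>     lookup.map_or(true, |key| key.is_empty())
> }
> ```
>
> The check does not detect an invalid key. A placeholder such as `your-api-key-goes-here` passes it and fails later, when the first request is sent.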
>
> ### Tool and Response Errors
>
> * `Unable to list tools from server`: Verify the server starts successfully and communicates over stdio
> * `[... failed: ...]` in the output: The server rejected the tool call. The message also goes to Claude as a failed `tool_result`, so Claude may retry with different arguments
> * `Tool ... declares an output schema but returned no structured content` or `Structured content from tool ... does not match its output schema`: The server's result does not satisfy its own `outputSchema`
> * `Anthropic request failed with ...`: The response body follows the status and names the cause, such as an invalid key or insufficient credits
> * `[Stopped after 10 tool-use turns]`: The query reached `MAX_TOOL_TURNS`. Raise the constant for workflows that need more rounds

> [tab] Java
>
> > [!NOTE]
> >
> > This client uses MCP protocol version 2025-11-25, as supported by the latest stable release of the Java SDK. It connects to servers that accept that version, but not to servers that accept only 2026-07-28. See [backward compatibility](/specification/2026-07-28/basic/versioning#backward-compatibility-with-initialization-based-versions).
>
> > [!NOTE]
> >
> > This is a quickstart demo based on Spring AI MCP auto-configuration and boot starters.
> > To learn how to create sync and async MCP clients manually, consult the [Java SDK Client](https://java.sdk.modelcontextprotocol.io/) documentation.
>
> This example demonstrates how to build an interactive chatbot that combines Spring AI's Model Context Protocol (MCP) support with the [Brave Search MCP Server](https://github.com/modelcontextprotocol/servers-archived/tree/main/src/brave-search). The chatbot is powered by Anthropic's Claude model and can search the web through Brave Search, so you can ask natural-language questions about real-time web data.
>
> [You can find the complete code for this tutorial here.](https://github.com/spring-projects/spring-ai-examples/tree/main/model-context-protocol/web-search/brave-chatbot)
>
> ## System Requirements
>
> Before starting, ensure your system meets these requirements:
>
> * Java 17 or higher
> * Maven 3.6+
> * npm
> * Anthropic API key (Claude)
> * Brave Search API key
>
> ## Setting Up Your Environment
>
> 1. Install [npm](https://docs.npmjs.com/downloading-and-installing-node-js-and-npm), which includes `npx`.
>
> 2. Clone the repository:
>
>    ```bash theme={null}
>    git clone https://github.com/spring-projects/spring-ai-examples.git
>    cd spring-ai-examples/model-context-protocol/web-search/brave-chatbot
>    ```
>
> 3. Set up your API keys:
>
>    ```bash theme={null}
>    export ANTHROPIC_API_KEY='your-anthropic-api-key-here'
>    export BRAVE_API_KEY='your-brave-api-key-here'
>    ```
>
> 4. Build the application:
>
>    ```bash theme={null}
>    ./mvnw clean install
>    ```
>
> 5. Run the application using Maven:
>
>    ```bash theme={null}
>    ./mvnw spring-boot:run
>    ```
>
> > [!WARNING]
> >
> > Make sure you keep your `ANTHROPIC_API_KEY` and `BRAVE_API_KEY` secure!
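>
> To confirm both keys are exported before starting the application, without printing their values, you could use a small check like this sketch. The `require_env` helper is hypothetical and not part of the example repository:
>
> ```bash theme={null}
> # Hypothetical helper: report each named variable that is not exported or is empty.
> # printenv only sees exported variables, which is what child processes inherit.
> require_env() {
>   local name missing=0
>   for name in "$@"; do
>     if [ -z "$(printenv "$name")" ]; then
>       echo "missing: $name" >&2
>       missing=1
>     fi
>   done
>   return "$missing"
> }
> ```
>
> For example, `require_env ANTHROPIC_API_KEY BRAVE_API_KEY && ./mvnw spring-boot:run` starts the application only when both keys are present.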
>
> ## How It Works
>
> The application integrates Spring AI with the Brave Search MCP server through several components:
>
> ### MCP Client Configuration
>
> 1. Required dependencies in `pom.xml`:
>
> ```xml theme={null}
> <dependency>
>     <groupId>org.springframework.ai</groupId>
>     <artifactId>spring-ai-starter-mcp-client</artifactId>
> </dependency>
> <dependency>
>     <groupId>org.springframework.ai</groupId>
>     <artifactId>spring-ai-starter-model-anthropic</artifactId>
> </dependency>
> ```
>
> 2. Application properties (`application.yml`):
>
> ```yml theme={null}
> spring:
>   ai:
>     mcp:
>       client:
>         enabled: true
>         name: brave-search-client
>         version: 1.0.0
>         type: SYNC
>         request-timeout: 20s
>         stdio:
>           servers-configuration: classpath:/mcp-servers-config.json
>         toolcallback:
>           enabled: true
>     anthropic:
>       api-key: ${ANTHROPIC_API_KEY}
> ```
>
> This configuration makes `spring-ai-starter-mcp-client` create one or more `McpClient` instances based on the provided server configuration.
> The `spring.ai.mcp.client.toolcallback.enabled=true` property enables the tool callback mechanism, which automatically registers all MCP tools as Spring AI tools.
> It is enabled by default.
>
> 3. MCP Server Configuration (`mcp-servers-config.json`):
>
> ```json theme={null}
> {
>   "mcpServers": {
>     "brave-search": {
>       "command": "npx",
>       "args": ["-y", "@modelcontextprotocol/server-brave-search@0.6.2"],
>       "env": {
>         "BRAVE_API_KEY": "<PUT YOUR BRAVE API KEY>"
>       }
>     }
>   }
> }
> ```
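>
> Replacing the placeholder in a file under version control makes it easy to commit a real key. One option, sketched here, is to generate the same JSON from the exported `BRAVE_API_KEY` and keep it outside the repository. The `render_brave_config` helper is hypothetical, and it assumes the key contains no quotes or backslashes:
>
> ```bash theme={null}
> # Hypothetical helper: print the server configuration with the key filled in.
> # Assumption: the key has no characters that need JSON escaping.
> render_brave_config() {
>   if [ -z "${BRAVE_API_KEY:-}" ]; then
>     echo "BRAVE_API_KEY is not set" >&2
>     return 1
>   fi
>   cat <<EOF
> {
>   "mcpServers": {
>     "brave-search": {
>       "command": "npx",
>       "args": ["-y", "@modelcontextprotocol/server-brave-search@0.6.2"],
>       "env": {
>         "BRAVE_API_KEY": "$BRAVE_API_KEY"
>       }
>     }
>   }
> }
> EOF
> }
> ```
>
> For example, `(umask 077; render_brave_config > "$HOME/mcp-servers-config.json")` writes a file only you can read. Assuming the property accepts a `file:` resource as well as `classpath:`, you can then point `servers-configuration` at that file.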
>
> ### Chat Implementation
>
> The chatbot is implemented using Spring AI's `ChatClient` with MCP tool integration:
>
> ```java theme={null}
> var chatClient = chatClientBuilder
>     .defaultSystem("You are useful assistant, expert in AI and Java.")
>     .defaultTools(SyncMcpToolCallbackProvider.builder().mcpClients(mcpSyncClients).build())
>     .defaultAdvisors(MessageChatMemoryAdvisor.builder(MessageWindowChatMemory.builder().build()).build())
>     .build();
> ```
>
> Key features:
>
> * Uses Claude for natural language understanding
> * Integrates Brave Search through MCP for real-time web search
> * Maintains conversation memory using `MessageWindowChatMemory`
> * Runs as an interactive command-line application
>
> ### Build and Run
>
> ```bash theme={null}
> ./mvnw clean install
> java -jar ./target/ai-mcp-brave-chatbot-0.0.1-SNAPSHOT.jar
> ```
>
> or
>
> ```bash theme={null}
> ./mvnw spring-boot:run
> ```
>
> The application starts an interactive chat session where you can ask questions. The chatbot calls Brave Search whenever it needs information from the web to answer.
>
> The chatbot can:
>
> * Answer questions using its built-in knowledge
> * Perform web searches when needed using Brave Search
> * Remember context from previous messages in the conversation
> * Combine information from multiple sources to provide comprehensive answers
>
> ### Advanced Configuration
>
> The MCP client supports additional configuration options:
>
> * Client customization through `McpClientCustomizer<McpClient.SyncSpec>` or `McpClientCustomizer<McpClient.AsyncSpec>` beans
> * Multiple clients with multiple transport types: `STDIO` and Streamable HTTP
> * Integration with Spring AI's tool execution framework
> * Automatic client initialization and lifecycle management
>
> To connect to a remote MCP server over Streamable HTTP, configure a connection URL:
>
> ```properties theme={null}
> spring.ai.mcp.client.streamable-http.connections.server1.url=http://localhost:8080
> ```
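>
> Before wiring up a remote server, it can help to check that it answers an `initialize` request for the protocol version this client uses. The following is a minimal sketch with `curl`. The helper names and the `probe` client name are hypothetical, and the `/mcp` path in the usage example is an assumption about where your server exposes its endpoint:
>
> ```bash theme={null}
> # Hypothetical helper: a JSON-RPC initialize request for protocol version 2025-11-25.
> # The clientInfo name and version are placeholders.
> initialize_request() {
>   printf '%s' '{"jsonrpc":"2.0","id":1,"method":"initialize","params":{"protocolVersion":"2025-11-25","capabilities":{},"clientInfo":{"name":"probe","version":"0.0.1"}}}'
> }
>
> # Hypothetical helper: POST the request to the endpoint URL given as $1 and show
> # the response headers and body. The server may reply with JSON or an SSE stream,
> # so the Accept header lists both.
> probe_mcp() {
>   curl --silent --show-error --include --max-time 10 \
>     --header 'Content-Type: application/json' \
>     --header 'Accept: application/json, text/event-stream' \
>     --data "$(initialize_request)" \
>     "$1"
> }
> ```
>
> For example, run `probe_mcp http://localhost:8080/mcp`. A response containing a `result` object suggests the server accepts initialization-based clients like this one.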
>
> For WebFlux-based applications, you can use the WebFlux starter instead:
>
> ```xml theme={null}
> <dependency>
>     <groupId>org.springframework.ai</groupId>
>     <artifactId>spring-ai-starter-mcp-client-webflux</artifactId>
> </dependency>
> ```
>
> This starter provides similar functionality but uses a WebFlux-based Streamable HTTP transport, which is recommended for production deployments.

> [tab] Kotlin
>
> > [!NOTE]
> >
> > This client uses MCP protocol version 2025-11-25, as supported by the latest stable release of the Kotlin SDK. It connects to servers that accept that version, but not to servers that accept only 2026-07-28. See [backward compatibility](/specification/2026-07-28/basic/versioning#backward-compatibility-with-initialization-based-versions).
>
> [You can find the complete code for this tutorial here.](https://github.com/modelcontextprotocol/kotlin-sdk/tree/main/samples/kotlin-mcp-client)
>
> ## System Requirements
>
> Before starting, ensure your system meets these requirements:
>
> * JDK 17 or higher
> * Anthropic API key (Claude)
>
> ## Setting up your environment
>
> First, let's install `java` and `gradle` if you haven't already.
> You can download `java` from the [official Oracle JDK website](https://www.oracle.com/java/technologies/downloads/).
> Verify your `java` installation:
>
> ```bash theme={null}
> java --version
> ```
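>
> If you want to check the JDK 17 requirement from a script, a sketch like this could work. It assumes the first line of `java --version` has the version as its second field (for example `openjdk 17.0.2 2022-01-18`), and both helper names are hypothetical:
>
> ```bash theme={null}
> # Hypothetical helper: read `java --version` output on stdin, print the major version.
> # Assumption: the version string is the second field of the first line.
> java_major() {
>   awk 'NR == 1 { split($2, parts, /[.+-]/); print parts[1] }'
> }
>
> # Hypothetical helper: succeed only when JDK 17 or higher is on the PATH.
> # JDK 8 does not accept --version, so it yields no output and fails the check.
> check_jdk() {
>   local major
>   major=$(java --version 2>/dev/null | java_major)
>   if [ -n "$major" ] && [ "$major" -ge 17 ]; then
>     echo "JDK $major found"
>   else
>     echo "JDK 17 or higher is required" >&2
>     return 1
>   fi
> }
> ```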
>
> Now, let's create and set up your project:
>
> ```bash macOS/Linux theme={null}
> # Create a new directory for our project
> mkdir kotlin-mcp-client
> cd kotlin-mcp-client
>
> # Initialize a new Kotlin project
> gradle init
> ```
>
> ```powershell Windows theme={null}
> # Create a new directory for our project
> md kotlin-mcp-client
> cd kotlin-mcp-client
>
> # Initialize a new Kotlin project
> gradle init
> ```
>
> When `gradle init` prompts you, select **Application** as the project type and **Kotlin** as the programming language.
>
> Alternatively, you can create a Kotlin application using the [IntelliJ IDEA project wizard](https://kotlinlang.org/docs/jvm-get-started.html).
>
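> The paths in this tutorial assume a single-project layout, with `build.gradle.kts` and `src/` in the project root. If `gradle init` generated an `app` subproject, edit `app/build.gradle.kts` instead and expect the JAR under `app/build/libs/`, named after that subproject. Remove any generated sample tests, since this build file declares no test dependencies.
>
> After creating the project, replace the contents of your `build.gradle.kts` with: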
>
> ```kotlin build.gradle.kts theme={null}
> // Check latest versions at https://github.com/modelcontextprotocol/kotlin-sdk/releases
> val mcpVersion = "0.16.0"
> val ktorVersion = "3.2.3"
> val anthropicVersion = "2.15.0"
> val slf4jVersion = "2.0.17"
>
> plugins {
>     kotlin("jvm") version "2.3.20"
>     id("com.gradleup.shadow") version "8.3.9"
>     application
> }
>
> version = "0.1.0"
>
> repositories {
>     mavenCentral()
> }
>
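> application {
>     mainClass.set("MainKt")
> }
>
> // Forward terminal input so the chat loop can read queries under `./gradlew run`
> tasks.named<JavaExec>("run") {
>     standardInput = System.`in`
> }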
>
> dependencies {
>     implementation("io.modelcontextprotocol:kotlin-sdk:$mcpVersion")
>     implementation("io.ktor:ktor-client-cio:$ktorVersion")
>     implementation("com.anthropic:anthropic-java:$anthropicVersion")
>     implementation("org.slf4j:slf4j-simple:$slf4jVersion")
> }
> ```
>
> Verify that everything is set up correctly:
>
> ```bash theme={null}
> ./gradlew build
> ```
>
> ## Setting up your API key
>
> You'll need an Anthropic API key from the [Claude Console](https://platform.claude.com/keys/api-keys).
>
> Set up your API key:
>
> ```bash theme={null}
> export ANTHROPIC_API_KEY='your-anthropic-api-key-here'
> ```
>
> > [!WARNING]
> >
> > Make sure you keep your `ANTHROPIC_API_KEY` secure!
>
> ## Creating the Client
>
> ### Basic Client Structure
>
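> First, let's create the basic client class in `src/main/kotlin/Main.kt`. Leave out the `package` declaration so the compiled class matches the `MainKt` main class set in the build file: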
>
> ```kotlin theme={null}
> private const val MODEL = "claude-haiku-5-5"
> // The model thinks adaptively unless told otherwise, and max_tokens caps thinking
> // plus the reply, so leave room for both.
> private const val MAX_TOKENS = 10_000L
> private const val MAX_TOOL_TURNS = 10
>
> class MCPClient(apiKey: String) : AutoCloseable {
>     private val anthropic = AnthropicOkHttpClient.builder()
>         .apiKey(apiKey)
>         .build()
>
>     private val mcp: Client = Client(
>         clientInfo = Implementation(name = "mcp-client-cli", version = "1.0.0")
>     )
>     private var serverProcess: Process? = null
>     private lateinit var tools: List<ToolUnion>
>
>     // methods will go here
>
>     override fun close() {
>         runBlocking {
>             mcp.close()
>         }
>         serverProcess?.destroy()
>         anthropic.close()
>     }
> }
> ```
>
> ### Server connection management
>
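> Next, we'll implement the method that connects to an MCP server. Add it inside the `MCPClient` class. It launches the server as a child process, connects over stdio, and converts the server's tool list into Anthropic tool definitions: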
>
> ```kotlin theme={null}
> suspend fun connectToServer(serverScriptPath: String) {
>     val command = buildList {
>         when (serverScriptPath.substringAfterLast(".")) {
>             "js" -> add("node")
>             "py" -> add(if (System.getProperty("os.name").lowercase().contains("win")) "python" else "python3")
>             "jar" -> addAll(listOf("java", "-jar"))
>             else -> throw IllegalArgumentException("Server script must be a .js, .py or .jar file")
>         }
>         add(serverScriptPath)
>     }
>
>     val process = ProcessBuilder(command).start()
>     serverProcess = process
>
>     val transport = StdioClientTransport(
>         input = process.inputStream.asSource().buffered(),
>         output = process.outputStream.asSink().buffered(),
>     )
>
>     mcp.connect(transport)
>
>     val toolsResult = mcp.listTools()
>     tools = toolsResult.tools.map { tool ->
>         ToolUnion.ofTool(
>             Tool.builder()
>                 .name(tool.name)
>                 .description(tool.description ?: "")
>                 .inputSchema(
>                     Tool.InputSchema.builder()
>                         .type(JsonValue.from(tool.inputSchema.type))
>                         .properties(tool.inputSchema.properties?.toJsonValue() ?: EmptyJsonObject.toJsonValue())
>                         .putAdditionalProperty("required", JsonValue.from(tool.inputSchema.required))
>                         .build(),
>                 )
>                 .build(),
>         )
>     }
>     println("Connected to server with tools: ${tools.joinToString(", ") { it.tool().get().name() }}")
> }
> ```
>
> > [accordion] JsonObject.toJsonValue() helper
> >
> > This helper converts a kotlinx.serialization `JsonObject` to an Anthropic SDK `JsonValue` using Jackson:
> >
> > ```kotlin theme={null}
> > private fun JsonObject.toJsonValue(): JsonValue {
> >     val mapper = ObjectMapper()
> >     val node = mapper.readTree(this.toString())
> >     return JsonValue.fromJsonNode(node)
> > }
> > ```
>
> ### Query processing logic
>
> Now let's add the core functionality for processing queries and handling tool calls. Claude can request several tools in one turn and can request more after reading their results, so the client runs a loop: it executes every requested tool, sends all of the results back in one message, and repeats until Claude answers without tool calls or `MAX_TOOL_TURNS` is reached:
>
> ```kotlin theme={null}
> suspend fun processQuery(query: String): String {
>     val messages = mutableListOf(
>         MessageParam.builder()
>             .role(MessageParam.Role.USER)
>             .content(query)
>             .build(),
>     )
>
>     var response = anthropic.messages().create(
>         MessageCreateParams.builder()
>             .model(MODEL)
>             .maxTokens(MAX_TOKENS)
>             .messages(messages)
>             .tools(tools)
>             .build(),
>     )
>
>     val finalText = mutableListOf<String>()
>
>     repeat(MAX_TOOL_TURNS) {
>         val toolUses = mutableListOf<ToolUseBlock>()
>         response.content().forEach { block ->
>             when {
>                 block.isText() -> finalText.add(block.text().get().text())
>                 block.isToolUse() -> toolUses.add(block.toolUse().get())
>             }
>         }
>
>         if (toolUses.isEmpty()) return finalText.joinToString("\n")
>
>         val toolResults = toolUses.map { toolUse ->
>             val toolArgs = toolUse._input().convert(object : TypeReference<Map<String, JsonValue>>() {})
>             finalText.add("[Calling tool ${toolUse.name()} with args $toolArgs]")
>
>             val result = mcp.callTool(
>                 name = toolUse.name(),
>                 arguments = toolArgs ?: emptyMap(),
>             )
>
>             // content is a list of block types, so forward only the text ones. MCP
>             // and Anthropic block shapes differ, so other kinds need converting.
>             ContentBlockParam.ofToolResult(
>                 ToolResultBlockParam.builder()
>                     .toolUseId(toolUse.id())
>                     .content(result.content.filterIsInstance<TextContent>().joinToString("\n") { it.text })
>                     .apply { if (result.isError == true) isError(true) }
>                     .build(),
>             )
>         }
>
>         // Replay the full assistant turn, tool_use blocks included, then send
>         // every tool result of this turn in one user message.
>         messages.add(
>             MessageParam.builder()
>                 .role(MessageParam.Role.ASSISTANT)
>                 .contentOfBlockParams(response.content().map { it.toParam() })
>                 .build(),
>         )
>         messages.add(
>             MessageParam.builder()
>                 .role(MessageParam.Role.USER)
>                 .contentOfBlockParams(toolResults)
>                 .build(),
>         )
>
>         response = anthropic.messages().create(
>             MessageCreateParams.builder()
>                 .model(MODEL)
>                 .maxTokens(MAX_TOKENS)
>                 .messages(messages)
>                 .tools(tools)
>                 .build(),
>         )
>     }
>
>     // The turn cap was hit. Keep the last response's text. If it asked for
>     // more tools, say they were not run.
>     var wantsTools = false
>     response.content().forEach { block ->
>         when {
>             block.isText() -> finalText.add(block.text().get().text())
>             block.isToolUse() -> wantsTools = true
>         }
>     }
>     if (wantsTools) finalText.add("[Stopped after $MAX_TOOL_TURNS tool-use turns]")
>
>     return finalText.joinToString("\n")
> }
> ```
>
> `callTool` returns a `CallToolResult`. Its `content` is a list of blocks, which is why the code narrows to `TextContent` before reading `.text`. A tool that fails does not throw here: it answers with `isError` set, and passing that flag on through `ToolResultBlockParam` lets Claude read the message and try something else. Every tool result carries the `id` of the `tool_use` block it answers, and the assistant turn goes back exactly as returned, so the conversation stays valid for the next call.
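>
> To see roughly what that user message looks like as Messages API JSON, this sketch prints one successful and one failed result in a single message. The helper name, the IDs, and the result texts are hypothetical, and the helper assumes the text needs no JSON escaping:
>
> ```bash theme={null}
> # Hypothetical helper. $1: tool_use id, $2: result text, $3: "true" if the tool failed.
> # Assumption: the text has no quotes, backslashes, or newlines.
> tool_result_block() {
>   local error_field=""
>   # Like the Kotlin code, set the error flag only for failed calls.
>   if [ "${3:-}" = "true" ]; then
>     error_field=',"is_error":true'
>   fi
>   printf '{"type":"tool_result","tool_use_id":"%s","content":"%s"%s}' "$1" "$2" "$error_field"
> }
>
> # Both results of the turn travel together in one user message (placeholder values).
> printf '{"role":"user","content":[%s,%s]}\n' \
>   "$(tool_result_block toolu_example_1 'Sunny')" \
>   "$(tool_result_block toolu_example_2 'Unknown city' true)"
> ```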
>
> ### Interactive chat
>
> Next, we'll add the chat loop, which reads one query per line until you type `quit` or the input ends:
>
> ```kotlin theme={null}
> suspend fun chatLoop() {
>     println("\nMCP Client Started!")
>     println("Type your queries or 'quit' to exit.")
>
>     while (true) {
>         print("\nQuery: ")
>         val message = readlnOrNull() ?: break
>         if (message.trim().lowercase() == "quit") break
>
>         try {
>             val response = processQuery(message)
>             println("\n$response")
>         } catch (e: Exception) {
>             println("\nError: ${e.message}")
>         }
>     }
> }
> ```
>
> ### Main entry point
>
> Finally, we'll add the top-level `main` function, outside the `MCPClient` class:
>
> ```kotlin theme={null}
> fun main(args: Array<String>) = runBlocking {
>     require(args.isNotEmpty()) { "Usage: java -jar <path> <path_to_server_script>" }
>
>     val apiKey = System.getenv("ANTHROPIC_API_KEY")
>     require(!apiKey.isNullOrBlank()) { "ANTHROPIC_API_KEY environment variable is not set" }
>
>     val client = MCPClient(apiKey)
>     client.use {
>         client.connectToServer(args.first())
>         client.chatLoop()
>     }
> }
> ```
>
> ## Running the client
>
> To run your client with any MCP server:
>
> ```bash theme={null}
> ./gradlew build
>
> # Run the client
> java -jar build/libs/kotlin-mcp-client-0.1.0-all.jar path/to/server.jar # JVM server
> java -jar build/libs/kotlin-mcp-client-0.1.0-all.jar path/to/server.py  # Python server
> java -jar build/libs/kotlin-mcp-client-0.1.0-all.jar path/to/build/index.js # Node server
> ```
>
> Alternatively, you can run directly with Gradle:
>
> ```bash theme={null}
> ./gradlew run --args="path/to/server.jar"
> ```
>
> > [!NOTE]
> >
> > If you're continuing the weather tutorial from the server quickstart, your command might look something like this: `java -jar build/libs/kotlin-mcp-client-0.1.0-all.jar .../samples/weather-stdio-server/build/libs/weather-stdio-server-0.1.0-all.jar`
>
> **The client will:**
>
> 1. Connect to the specified server
> 2. List available tools
> 3. Start an interactive chat session where you can:
>    * Enter queries
>    * See tool executions
>    * Get responses from Claude
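>
> Because `chatLoop` reads queries line by line from standard input, you can also script a session, which is handy for a quick smoke test. This is a minimal sketch, and the `ask_client` helper is hypothetical:
>
> ```bash theme={null}
> # Hypothetical helper. $1: server path, remaining arguments: one query each.
> # Sends every query on its own line, then "quit" to end the session.
> ask_client() {
>   local server="$1"
>   shift
>   printf '%s\n' "$@" quit |
>     java -jar build/libs/kotlin-mcp-client-0.1.0-all.jar "$server"
> }
> ```
>
> For example, `ask_client path/to/server.jar "Which tools do you have?"` sends one query and exits. Each query starts a fresh conversation, since `processQuery` builds a new message list on every call.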
>
> ## How it works
>
> Here's a high-level sequence diagram of the workflow:
>
> ```mermaid theme={null}
> ---
> config:
>     theme: neutral
> ---
> sequenceDiagram
>     actor User
>     participant Client
>     participant Claude
>     participant MCP_Server as MCP Server
>     participant Tools
>
>     User->>Client: Send query
>     Client<<->>MCP_Server: Get available tools
>     Client->>Claude: Send query with tool descriptions
>     loop Until Claude answers without tool_use blocks, or MAX_TOOL_TURNS is reached
>         Claude-->>Client: Return tool_use blocks
>         Client->>MCP_Server: Request every tool execution
>         MCP_Server->>Tools: Execute chosen tools
>         Tools-->>MCP_Server: Return results
>         MCP_Server-->>Client: Send results
>         Client->>Claude: Replay assistant turn, send all tool results in one message
>     end
>     Claude-->>Client: Provide final response
>     Client-->>User: Display response
> ```
>
> When you submit a query:
>
> 1. The client gets the list of available tools from the server
> 2. Your query is sent to Claude along with tool descriptions
> 3. Claude decides which tools (if any) to use
> 4. The client executes every requested tool call through the server and forwards the `isError` flag of any call that failed
> 5. The client replays the assistant turn and sends all tool results back to Claude in one message, with the tool descriptions attached again
> 6. Steps 3 to 5 repeat until Claude answers without tool calls or `MAX_TOOL_TURNS` is reached
> 7. The response is displayed to you
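>
> The loop makes one initial request to Claude plus one request per tool turn, so a single query costs at most `MAX_TOOL_TURNS + 1` API calls. The sketch below models only that control flow, with no real API or tool calls. The `simulate_query` helper and its `wanted` parameter are hypothetical:
>
> ```bash theme={null}
> MAX_TOOL_TURNS=10
>
> # Hypothetical model of processQuery. $1 (wanted) is how many consecutive
> # responses from Claude contain tool_use blocks before it gives a final answer.
> simulate_query() {
>   local wanted="$1" calls=1 turn=0  # calls starts at 1 for the initial request
>   while [ "$turn" -lt "$MAX_TOOL_TURNS" ]; do
>     if [ "$turn" -ge "$wanted" ]; then  # no tool_use blocks: final answer
>       echo "calls=$calls stopped=no"
>       return 0
>     fi
>     turn=$((turn + 1))    # run the requested tools
>     calls=$((calls + 1))  # send the results back to Claude
>   done
>   # Cap reached: the last response may still ask for tools, which are not run.
>   if [ "$wanted" -gt "$MAX_TOOL_TURNS" ]; then
>     echo "calls=$calls stopped=yes"
>   else
>     echo "calls=$calls stopped=no"
>   fi
> }
>
> simulate_query 0   # prints "calls=1 stopped=no"
> simulate_query 2   # prints "calls=3 stopped=no"
> simulate_query 11  # prints "calls=11 stopped=yes"
> ```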
>
> ## Best practices
>
> 1. **Error Handling**
>    * Check `result.isError` on every tool result and forward it with `isError(true)`, since a failing tool answers with that flag instead of throwing
>    * Keep `MAX_TOOL_TURNS` in place so a run that keeps requesting tools stops with a visible message
>    * Leverage Kotlin's type system to model errors explicitly
>    * Wrap external tool and API calls in `try-catch` blocks when exceptions are possible
>    * Provide clear and meaningful error messages
>    * Handle network timeouts and connection issues gracefully
> 2. **Security**
>    * Store API keys and secrets securely in `local.properties`, environment variables, or secret managers
>    * Validate all external responses to avoid unexpected or unsafe data usage
>    * Be cautious with permissions and trust boundaries when using tools
> 3. **Environment**
>    * Set `ANTHROPIC_API_KEY` through environment variables rather than hardcoding
>    * Use `.env` files with appropriate `.gitignore` rules for local development
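>
> The client reads the key with `System.getenv`, so it does not load a `.env` file by itself. One way to bridge the gap is to export the file's variables in your shell before launching the client. This sketch assumes the file holds shell-compatible `KEY=value` lines that you trust, and both helper names are hypothetical:
>
> ```bash theme={null}
> # Hypothetical helper: export every variable assigned in the file given as $1.
> # Assumption: the file is trusted, because it is executed as shell code.
> load_env() {
>   set -a   # mark new assignments for export
>   . "$1"
>   set +a
> }
>
> # Hypothetical helper: add .env to .gitignore unless it is already listed.
> ignore_env() {
>   grep -qxF '.env' .gitignore 2>/dev/null || printf '\n.env\n' >> .gitignore
> }
> ```
>
> For example, run `ignore_env` once, then `load_env ./.env` before starting the client.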
>
> ## Troubleshooting
>
> ### Server Path Issues
>
> * Double-check the path to your server script is correct
> * Use the absolute path if the relative path isn't working
> * For Windows users, make sure to use forward slashes (/) or escaped backslashes (\\) in the path
> * Make sure that the required runtime is installed (java for Java, npm for Node.js, or uv for Python)
> * Verify the server file has the correct extension (.jar for Java, .js for Node.js or .py for Python)
>
> Example of correct path usage:
>
> ```bash theme={null}
> # Relative path
> java -jar build/libs/kotlin-mcp-client-0.1.0-all.jar ./server/build/libs/server.jar
>
> # Absolute path
> java -jar build/libs/kotlin-mcp-client-0.1.0-all.jar /Users/username/projects/mcp-server/build/libs/server.jar
>
> # Windows path (either format works)
> java -jar build/libs/kotlin-mcp-client-0.1.0-all.jar C:/projects/mcp-server/build/libs/server.jar
> java -jar build/libs/kotlin-mcp-client-0.1.0-all.jar C:\\projects\\mcp-server\\build\\libs\\server.jar
> ```
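>
> These path checks can be scripted before launching the client. The following sketch mirrors the extension mapping in `connectToServer` for macOS and Linux (on Windows the client uses `python` instead of `python3`). Both helper names are hypothetical:
>
> ```bash theme={null}
> # Hypothetical helper: print the runtime the client would launch for a server file.
> runtime_for() {
>   case "$1" in
>     *.js)  echo node ;;
>     *.py)  echo python3 ;;
>     *.jar) echo java ;;
>     *)     echo "unsupported extension: $1" >&2; return 1 ;;
>   esac
> }
>
> # Hypothetical helper: check the extension, the file, and the runtime in turn.
> preflight() {
>   local runtime
>   runtime=$(runtime_for "$1") || return 1
>   if [ ! -f "$1" ]; then
>     echo "file not found: $1" >&2
>     return 1
>   fi
>   if ! command -v "$runtime" >/dev/null; then
>     echo "runtime not on PATH: $runtime" >&2
>     return 1
>   fi
>   echo "ok: $runtime"
> }
> ```
>
> For example, run `preflight ./server/build/libs/server.jar`.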
>
> ### Build Issues
>
> * Use `./gradlew build` or `./gradlew shadowJar` (not `./gradlew jar`) to create the shadow JAR with all dependencies
> * If you get JDK version errors, ensure your installed JDK is version 17 or higher
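>
> To tell a shadow JAR from a plain one, you can list its entries with the JDK's `jar` tool and look for bundled SDK classes. This sketch assumes the MCP SDK classes sit under `io/modelcontextprotocol/` and that your own code does not use that package. The helper name is hypothetical:
>
> ```bash theme={null}
> # Hypothetical helper: succeed when the JAR given as $1 bundles the MCP SDK.
> # Assumption: SDK classes are stored under io/modelcontextprotocol/.
> bundles_mcp_sdk() {
>   jar tf "$1" | grep '^io/modelcontextprotocol/' >/dev/null
> }
> ```
>
> For example, `bundles_mcp_sdk build/libs/kotlin-mcp-client-0.1.0-all.jar && echo "dependencies bundled"`.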
>
> ### Response Timing
>
> * The first response might take up to 30 seconds to return
> * This is normal and happens while:
>   * The server initializes
>   * Claude processes the query
>   * Tools are being executed
> * Subsequent responses are typically faster
> * Don't interrupt the process during this initial waiting period
>
> ### Common Error Messages
>
> If you see:
>
> * `Connection closed`: Check your server path, and run the server command directly to see whether it starts
> * `Tool execution failed`: Verify the tool's required environment variables are set
> * `[Stopped after 10 tool-use turns]`: Claude was still requesting tools when `MAX_TOOL_TURNS` ran out, so raise the cap or narrow the query
> * `ANTHROPIC_API_KEY environment variable is not set`: Export the key in the shell that launches the client
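>
> For `Connection closed`, it can help to talk to the server without the client. Over stdio, MCP messages are newline-delimited JSON-RPC, so a sketch like this can send one `initialize` request and print the first line the server writes back. The helper name, the `probe` client name, and the two-second wait are assumptions:
>
> ```bash theme={null}
> # Hypothetical helper: run the server command given as arguments, send it an
> # initialize request, and print the first line it writes to stdout.
> probe_stdio_server() {
>   # The clientInfo name and version are placeholders.
>   local request='{"jsonrpc":"2.0","id":1,"method":"initialize","params":{"protocolVersion":"2025-11-25","capabilities":{},"clientInfo":{"name":"probe","version":"0.0.1"}}}'
>   # Assumption: keeping stdin open for two seconds gives the server time to reply.
>   { printf '%s\n' "$request"; sleep 2; } | "$@" | head -n 1
> }
> ```
>
> For example, run `probe_stdio_server java -jar path/to/server.jar`. If the first line is not JSON, the server is probably writing logs to stdout, which corrupts the stdio transport.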

## Next steps

> [card] [Example servers](/examples)
>
> Check out our gallery of official MCP servers and implementations