# Build an MCP server
Source: https://modelcontextprotocol.io/docs/2026-07-28/develop/build-server

Get started building your own server to use in Claude for Desktop and other clients.

In this tutorial, we'll build a simple MCP weather server and connect it to a host, Claude for Desktop.

### What we'll be building

We'll build a server that exposes two tools: `get_alerts` and `get_forecast`. Then we'll connect the server to an MCP host (in this case, Claude for Desktop):

![](https://mintcdn.com/mcp/4ZXF1PrDkEaJvXpn/images/current-weather.png?fit=max\&auto=format\&n=4ZXF1PrDkEaJvXpn\&q=85\&s=dce7b2f8a06c20ba358e4bd2e75fa4c7)

> [!NOTE]
>
> Servers can connect to any client. We've chosen Claude for Desktop here for simplicity, but we also have a guide on [building your own client](/docs/2026-07-28/develop/build-client).

### Core MCP Concepts

MCP servers can provide three main types of capabilities:

1. **[Resources](/docs/2026-07-28/learn/server-concepts#resources)**: File-like data that can be read by clients (like API responses or file contents)
2. **[Tools](/docs/2026-07-28/learn/server-concepts#tools)**: Functions that can be called by the LLM (with user approval)
3. **[Prompts](/docs/2026-07-28/learn/server-concepts#prompts)**: Pre-written templates that help users accomplish specific tasks

This tutorial will primarily focus on tools.
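
To see what "calling a tool" means before an SDK hides the details, here is a minimal Python sketch of a server answering one JSON-RPC `tools/call` request. The `TOOLS` table, the `handle` function, and the canned `get_alerts` body are hypothetical, and the messages are simplified: they leave out error handling and any metadata your protocol revision may require.

```python theme={null}
import json


# Hypothetical stand-in for a real tool; it returns a canned answer.
def get_alerts(state: str) -> str:
    return f"No active alerts for {state.upper()}."


# Hypothetical registry that maps tool names to functions.
TOOLS = {"get_alerts": get_alerts}


def handle(line: str) -> str:
    """Answer one simplified tools/call request (no error handling)."""
    request = json.loads(line)
    params = request["params"]
    # Look the tool up by name and pass the arguments as keywords.
    text = TOOLS[params["name"]](**params["arguments"])
    result = {"resultType": "complete", "content": [{"type": "text", "text": text}]}
    # The response repeats the request id so the client can match them up.
    return json.dumps({"jsonrpc": "2.0", "id": request["id"], "result": result})


request_line = json.dumps(
    {
        "jsonrpc": "2.0",
        "id": 1,
        "method": "tools/call",
        "params": {"name": "get_alerts", "arguments": {"state": "ca"}},
    }
)
print(handle(request_line))
```

The SDKs take care of this parsing and dispatch, so in practice you only write the tool functions.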

> [tab] Python
>
> Let's get started with building our weather server! [You can find the complete code for what we'll be building here.](https://github.com/modelcontextprotocol/quickstart-resources/tree/main/weather-server-python)
>
> ### Prerequisite knowledge
>
> This quickstart assumes you have familiarity with:
>
> * Python
> * LLMs like Claude
>
> ### Logging in MCP Servers
>
> When implementing MCP servers, be careful about how you handle logging:
>
> **For STDIO-based servers:** Never write to stdout. Writing to stdout will corrupt the JSON-RPC messages and break your server. The `print()` function writes to stdout by default, so keep it out of a STDIO server entirely.
>
> **For HTTP-based servers:** Standard output logging is fine since it doesn't interfere with HTTP responses.
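>
> This minimal sketch shows why one stray `print()` breaks a STDIO server. It assumes a strict client that parses every line of the server's stdout as one JSON-RPC message; `read_messages` is a hypothetical helper, not part of the SDK. Run it as a standalone script, not inside your server.
>
> ```python theme={null}
> import json
>
>
> # Hypothetical strict client: every non-empty stdout line must be JSON.
> def read_messages(stdout_text: str) -> list[dict]:
>     return [json.loads(line) for line in stdout_text.splitlines() if line]
>
>
> reply = json.dumps({"jsonrpc": "2.0", "id": 1, "result": {}})
> clean = reply + "\n"
> # The same stream after the server ran print("Processing request").
> corrupted = "Processing request\n" + clean
>
> print(len(read_messages(clean)))  # 1
>
> try:
>     read_messages(corrupted)
> except json.JSONDecodeError as error:
>     print(f"Client could not parse the stream: {error}")
> ```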
>
> ### Best Practices
>
> * Use the standard library `logging` module, which writes to stderr by default.
> * Create one logger per module with `logging.getLogger(__name__)` and call it from your tools.
>
> ### Quick Examples
>
> ```python theme={null}
> import logging
>
> logger = logging.getLogger(__name__)
>
> # ❌ Bad (STDIO)
> print("Processing request")
>
> # ✅ Good (STDIO)
> logger.info("Processing request")  # writes to stderr
> ```
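>
> Until logging is configured, Python drops `INFO` messages because the root logger's default level is `WARNING`. The SDK may configure logging for you; if your messages don't appear, a minimal setup could look like this sketch. The `configure_logging` name and the format string are our own choices.
>
> ```python theme={null}
> import logging
> import sys
>
> logger = logging.getLogger(__name__)
>
>
> # Hypothetical helper: send INFO and above to stderr, never stdout.
> def configure_logging() -> None:
>     logging.basicConfig(
>         level=logging.INFO,
>         stream=sys.stderr,
>         format="%(levelname)s %(name)s: %(message)s",
>         force=True,  # replace any root handlers installed earlier
>     )
>
>
> configure_logging()
> logger.info("Processing request")
> ```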
>
> ### System requirements
>
> * Python 3.11 or higher installed.
> * You must use the [Python MCP SDK](https://github.com/modelcontextprotocol/python-sdk) 2.4.0 or higher (see the [SDK documentation](https://py.sdk.modelcontextprotocol.io/)).
>
> ### Set up your environment
>
> First, let's install `uv` and set up our Python project and environment:
>
> ```bash macOS/Linux theme={null}
> curl -LsSf https://astral.sh/uv/install.sh | sh
> ```
>
> ```powershell Windows theme={null}
> powershell -ExecutionPolicy ByPass -c "irm https://astral.sh/uv/install.ps1 | iex"
> ```
>
> Restart your terminal afterwards so that it picks up the `uv` command.
>
> Now, let's create and set up our project:
>
> ```bash macOS/Linux theme={null}
> # Create a new directory for our project
> uv init weather
> cd weather
>
> # Create virtual environment and activate it
> uv venv
> source .venv/bin/activate
>
> # Install dependencies
> uv add "mcp[cli]"
>
> # Create our server file
> touch weather.py
> ```
>
> ```powershell Windows theme={null}
> # Create a new directory for our project
> uv init weather
> cd weather
>
> # Create virtual environment and activate it
> uv venv
> .venv\Scripts\activate
>
> # Install dependencies
> uv add mcp[cli]
>
> # Create our server file
> new-item weather.py
> ```
>
> Now let's dive into building your server.
>
> ## Building your server
>
> ### Importing packages and setting up the instance
>
> Add these to the top of your `weather.py`:
>
> ```python theme={null}
> from typing import Annotated, Any
>
> import httpx2
> from mcp.server import MCPServer
> from mcp.server.mcpserver.exceptions import ToolError
> from mcp.types import CallToolResult, TextContent, ToolAnnotations
> from pydantic import BaseModel, Field
>
> # Initialize the MCP server.
> mcp = MCPServer("weather", version="1.0.0", subscriptions=False)
>
> # Constants
> NWS_API_BASE = "https://api.weather.gov"
> USER_AGENT = "weather-app/1.0"
>
> # Hints for hosts: both tools only read data, and they read it from an outside
> # service (the NWS API).
> WEATHER_TOOL_ANNOTATIONS = ToolAnnotations(
>     read_only_hint=True,
>     destructive_hint=False,
>     idempotent_hint=True,
>     open_world_hint=True,
> )
> ```
>
> `httpx2` is the HTTP client the SDK itself depends on, and `pydantic` is the library it uses for schemas, so installing `mcp` already brought them both in.
>
> The `MCPServer` class uses Python type hints and docstrings to automatically generate tool definitions, making it easy to create and maintain MCP tools. `subscriptions=False` keeps the server from claiming to send list-change notifications, which it never does.
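>
> As a rough illustration of how a signature can become a tool definition, here is a standard-library sketch. `describe_tool` and `JSON_TYPES` are hypothetical and handle only simple scalar parameters; this is not how the SDK is implemented, and it doesn't belong in `weather.py`.
>
> ```python theme={null}
> import inspect
> from typing import Any, Callable, get_type_hints
>
> # Assumption: only these scalar parameter types are supported.
> JSON_TYPES = {str: "string", int: "integer", float: "number", bool: "boolean"}
>
>
> # Hypothetical helper, not an SDK function.
> def describe_tool(fn: Callable[..., Any]) -> dict[str, Any]:
>     hints = get_type_hints(fn)
>     params = inspect.signature(fn).parameters
>     return {
>         "name": fn.__name__,
>         "description": inspect.getdoc(fn) or "",  # from the docstring
>         "inputSchema": {
>             "type": "object",
>             # Each type hint becomes a JSON Schema type.
>             "properties": {name: {"type": JSON_TYPES[hints[name]]} for name in params},
>             # Parameters without a default value are required.
>             "required": [
>                 name for name, param in params.items() if param.default is inspect.Parameter.empty
>             ],
>         },
>     }
>
>
> def get_forecast(latitude: float, longitude: float) -> str:
>     """Get weather forecast for a location."""
>     return ""
>
>
> print(describe_tool(get_forecast)["inputSchema"]["required"])  # ['latitude', 'longitude']
> ```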
>
> `WEATHER_TOOL_ANNOTATIONS` holds the [annotations](/specification/2026-07-28/schema#toolannotations) that both tools share. They tell a host that the tools only read data, and that the data comes from an outside service, so a host can, for example, run them without asking the user to confirm each call. Annotations are hints, not guarantees: a host should rely on them only for servers it trusts.
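>
> One way a host might act on these hints is sketched here. The policy and the `needs_confirmation` function are hypothetical, and each host makes its own rules; the key is the camelCase name (`readOnlyHint`) that appears in the protocol messages.
>
> ```python theme={null}
> # Hypothetical host-side policy, not part of the server or the SDK.
> def needs_confirmation(annotations: dict[str, bool], server_trusted: bool) -> bool:
>     # An untrusted server can claim anything, so ignore its hints.
>     if not server_trusted:
>         return True
>     # Skip the prompt only for tools that say they are read-only.
>     return not annotations.get("readOnlyHint", False)
>
>
> weather_hints = {"readOnlyHint": True, "openWorldHint": True}
>
> print(needs_confirmation(weather_hints, server_trusted=True))  # False
> print(needs_confirmation(weather_hints, server_trusted=False))  # True
> ```
>
> A missing hint falls back to asking the user, which is the safer default.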
>
> ### Data structures
>
> Next, let's define the data our tools return:
>
> ```python theme={null}
> class Alert(BaseModel):
>     """One active weather alert."""
>
>     event: str = Field(description="The kind of weather event")
>     area: str = Field(description="The area the alert covers")
>     severity: str = Field(description="How severe the event is")
>     description: str = Field(description="What is happening")
>     instructions: str = Field(description="What people in the area should do")
>
>
> class Alerts(BaseModel):
>     """Active weather alerts for a US state."""
>
>     alerts: list[Alert] = Field(description="Active alerts, empty if there are none")
>
>
> class Period(BaseModel):
>     """One period of a forecast."""
>
>     name: str = Field(description="Label for the period, e.g. Tonight or Tuesday")
>     temperature: int = Field(description="Forecast temperature")
>     temperature_unit: str = Field(description="Unit of the temperature, F or C")
>     wind_speed: str = Field(description="Wind speed, e.g. 10 to 15 mph")
>     wind_direction: str = Field(description="Wind direction as a compass point")
>     detailed_forecast: str = Field(description="Prose description of the period")
>
>
> class Forecast(BaseModel):
>     """The forecast for a location."""
>
>     latitude: float = Field(description="Latitude the forecast is for")
>     longitude: float = Field(description="Longitude the forecast is for")
>     periods: list[Period] = Field(description="The forecast periods, soonest first")
> ```
>
> The SDK turns `Alerts` and `Forecast` into the output schemas of the two tools. An output schema tells clients what shape of data to expect, and each `description` explains a field to whoever reads the schema.
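>
> To get a feel for that shape, you can ask Pydantic for the JSON Schema directly. This standalone sketch uses a trimmed `Alert` with a single field and assumes Pydantic v2; the schema the SDK publishes may differ in detail.
>
> ```python theme={null}
> import json
>
> from pydantic import BaseModel, Field
>
>
> # Trimmed copy of the model, for illustration only.
> class Alert(BaseModel):
>     """One active weather alert."""
>
>     event: str = Field(description="The kind of weather event")
>
>
> class Alerts(BaseModel):
>     """Active weather alerts for a US state."""
>
>     alerts: list[Alert] = Field(description="Active alerts, empty if there are none")
>
>
> # Nested models are placed under "$defs" and linked with "$ref".
> schema = Alerts.model_json_schema()
> print(json.dumps(schema, indent=2))
> ```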
>
> ### Helper functions
>
> Next, let's add our helper functions for querying and formatting the data from the National Weather Service API:
>
> ```python theme={null}
> async def make_nws_request(url: str) -> dict[str, Any] | None:
>     """Make a request to the NWS API with proper error handling."""
>     headers = {"User-Agent": USER_AGENT, "Accept": "application/geo+json"}
>     async with httpx2.AsyncClient() as client:
>         try:
>             response = await client.get(url, headers=headers, timeout=30.0)
>             response.raise_for_status()
>             return response.json()
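>         except Exception:
>             # Callers treat None as "the request failed" and raise a ToolError.
>             return None
>
>
> def format_alert(alert: Alert) -> str:
>     """Format one alert as text for the model to read."""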
>     return "\n".join(
>         [
>             f"Event: {alert.event}",
>             f"Area: {alert.area}",
>             f"Severity: {alert.severity}",
>             f"Description: {alert.description}",
>             f"Instructions: {alert.instructions}",
>         ]
>     )
>
>
> def format_period(period: Period) -> str:
>     """Format one forecast period as text for the model to read."""
>     return "\n".join(
>         [
>             f"{period.name}:",
>             f"Temperature: {period.temperature}°{period.temperature_unit}",
>             f"Wind: {period.wind_speed} {period.wind_direction}",
>             f"Forecast: {period.detailed_forecast}",
>         ]
>     )
> ```
>
> ### Implementing tool execution
>
> Each tool has a handler function that runs its logic when a client calls it. Let's add both handlers:
>
> ```python theme={null}
> # Returning a CallToolResult sends hand-formatted text alongside the structured
> # content; returning the model alone would send its JSON as the text.
> @mcp.tool(title="Get Weather Alerts", annotations=WEATHER_TOOL_ANNOTATIONS)
> async def get_alerts(
>     state: Annotated[str, Field(min_length=2, max_length=2, description="Two-letter US state code (e.g. CA, NY)")],
> ) -> Annotated[CallToolResult, Alerts]:
>     """Get weather alerts for a US state."""
>     state_code = state.upper()
>     url = f"{NWS_API_BASE}/alerts/active/area/{state_code}"
>     data = await make_nws_request(url)
>
>     if not data or "features" not in data:
>         raise ToolError(f"Unable to fetch alerts for {state_code}.")
>
>     # No alerts is an empty list, not an error.
>     #
>     # `or` rather than a `get` default: NWS sends these fields as explicit
>     # nulls rather than omitting them, and a default only covers a missing key.
>     alerts = Alerts(
>         alerts=[
>             Alert(
>                 event=props.get("event") or "Unknown",
>                 area=props.get("areaDesc") or "Unknown",
>                 severity=props.get("severity") or "Unknown",
>                 description=props.get("description") or "No description available",
>                 instructions=props.get("instruction") or "No specific instructions provided",
>             )
>             for props in (feature["properties"] for feature in data["features"])
>         ]
>     )
>
>     if alerts.alerts:
>         text = "\n---\n".join(format_alert(alert) for alert in alerts.alerts)
>     else:
>         text = f"No active alerts for {state_code}."
>     return CallToolResult(
>         content=[TextContent(type="text", text=text)],
>         structured_content=alerts.model_dump(mode="json"),
>     )
>
>
> @mcp.tool(title="Get Weather Forecast", annotations=WEATHER_TOOL_ANNOTATIONS)
> async def get_forecast(
>     latitude: Annotated[float, Field(ge=-90, le=90, description="Latitude of the location")],
>     longitude: Annotated[float, Field(ge=-180, le=180, description="Longitude of the location")],
> ) -> Annotated[CallToolResult, Forecast]:
>     """Get weather forecast for a location."""
>     # First get the forecast grid endpoint. NWS redirects coordinates with more
>     # than 4 decimal places, so round them.
>     points_url = f"{NWS_API_BASE}/points/{latitude:.4f},{longitude:.4f}"
>     points_data = await make_nws_request(points_url)
>
>     # Get the forecast URL from the points response
>     forecast_url = (points_data or {}).get("properties", {}).get("forecast")
>     if not forecast_url:
>         raise ToolError("Unable to fetch forecast data for this location.")
>
>     forecast_data = await make_nws_request(forecast_url)
>
>     if not forecast_data:
>         raise ToolError("Unable to fetch detailed forecast.")
>
>     periods = forecast_data["properties"]["periods"][:5]  # Only show next 5 periods
>     if not periods:
>         raise ToolError("No forecast periods available.")
>
>     forecast = Forecast(
>         latitude=latitude,
>         longitude=longitude,
>         periods=[
>             Period(
>                 name=period["name"],
>                 temperature=period["temperature"],
>                 temperature_unit=period["temperatureUnit"],
>                 wind_speed=period["windSpeed"],
>                 wind_direction=period["windDirection"],
>                 detailed_forecast=period["detailedForecast"],
>             )
>             for period in periods
>         ],
>     )
>
>     return CallToolResult(
>         content=[TextContent(type="text", text="\n---\n".join(format_period(period) for period in forecast.periods))],
>         structured_content=forecast.model_dump(mode="json"),
>     )
> ```
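>
> The choice of `or` over a `get` default in `get_alerts` is easy to miss, so here is a small standalone sketch. The `props` values are made up to mimic an alert whose `instruction` field is an explicit null.
>
> ```python theme={null}
> FALLBACK = "No specific instructions provided"
>
> # Made-up alert properties: the key is present, but its value is null.
> props = {"event": "Flood Warning", "instruction": None}
>
> # The default applies only when the key is missing, so None comes through.
> with_default = props.get("instruction", FALLBACK)
>
> # `or` replaces any falsy value: a missing key, None, or an empty string.
> with_or = props.get("instruction") or FALLBACK
>
> print(with_default)  # None
> print(with_or)  # No specific instructions provided
> ```
>
> Passing that `None` to `Alert` would fail validation, because `instructions` is declared as `str`.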
>
> Each tool returns its result in two forms:
>
> * `content` holds text for the model to read.
> * `structured_content` holds the same data as JSON that matches the tool's output schema, for applications to use directly. See [Structured Content](/specification/2026-07-28/server/tools#structured-content) in the specification.
>
> The return type `Annotated[CallToolResult, Forecast]` tells the SDK that the tool builds its own `CallToolResult`, and that `Forecast` describes its structured content. The `Field` constraints on the parameters, such as `ge=-90`, become part of the input schema, and the SDK rejects a call that breaks them before your code runs.
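>
> You can see both effects of a constraint with Pydantic alone. This standalone sketch assumes Pydantic v2 and uses `TypeAdapter` as a stand-in for the SDK's own validation step; `Latitude` and `is_valid_latitude` are hypothetical names.
>
> ```python theme={null}
> from typing import Annotated
>
> from pydantic import Field, TypeAdapter, ValidationError
>
> # The same constraint that get_forecast puts on its latitude parameter.
> Latitude = Annotated[float, Field(ge=-90, le=90)]
> adapter = TypeAdapter(Latitude)
>
> # `ge` and `le` appear as "minimum" and "maximum" in the JSON Schema.
> schema = adapter.json_schema()
> print(schema)
>
>
> # Hypothetical helper: True if the value passes the constraint.
> def is_valid_latitude(value: float) -> bool:
>     try:
>         adapter.validate_python(value)
>     except ValidationError:
>         return False
>     return True
>
>
> print(is_valid_latitude(38.58))  # True
> print(is_valid_latitude(120.0))  # False
> ```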
>
> When a request to the weather service fails, the tool raises a `ToolError`. The client receives it as a tool result marked as an error, so the model can see what went wrong.
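>
> From the client's side, a successful call and a failed call might look like this simplified sketch. The field names are the protocol's camelCase ones (`structuredContent`, `isError`), other result fields are left out, the exact error text is an assumption, and `read_alerts` is a hypothetical helper.
>
> ```python theme={null}
> from typing import Any
>
> # Simplified result of a successful get_alerts call.
> ok_result = {
>     "content": [{"type": "text", "text": "No active alerts for CA."}],
>     "structuredContent": {"alerts": []},
> }
>
> # Simplified result after the tool raised a ToolError (text is illustrative).
> error_result = {
>     "content": [{"type": "text", "text": "Unable to fetch alerts for CA."}],
>     "isError": True,
> }
>
>
> # Hypothetical client-side helper.
> def read_alerts(result: dict[str, Any]) -> list[dict[str, Any]]:
>     if result.get("isError", False):
>         # The text content explains what went wrong.
>         raise RuntimeError(result["content"][0]["text"])
>     return result["structuredContent"]["alerts"]
>
>
> print(read_alerts(ok_result))  # []
> ```
>
> An empty list and a failed request stay distinguishable: `get_alerts` doesn't treat "no alerts" as an error.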
>
> ### Running the server
>
> Finally, let's initialize and run the server:
>
> ```python theme={null}
> def main():
>     # Initialize and run the server
>     mcp.run(transport="stdio")
>
>
> if __name__ == "__main__":
>     main()
> ```
>
> Your server is complete! Run `uv run weather.py` to start the MCP server, which will listen for messages from MCP hosts.
>
> Let's now test your server from an existing MCP host, Claude for Desktop.
>
> ## Testing your server with Claude for Desktop
>
> First, make sure you have Claude for Desktop installed. [You can install the latest version here.](https://claude.ai/download) If you already have Claude for Desktop, **make sure it's updated to the latest version.**
>
> Next, configure Claude for Desktop for the MCP servers you want to use. Open its configuration file, `claude_desktop_config.json`, in a text editor, and create the file if it doesn't exist. On macOS it lives at `~/Library/Application Support/Claude/claude_desktop_config.json`; the location differs on Linux and Windows.
>
> For example, if you have [VS Code](https://code.visualstudio.com/) installed:
>
> ```bash Linux theme={null}
> code ~/.config/Claude/claude_desktop_config.json
> ```
>
> ```bash macOS theme={null}
> code ~/Library/Application\ Support/Claude/claude_desktop_config.json
> ```
>
> ```powershell Windows theme={null}
> code $env:AppData\Claude\claude_desktop_config.json
> ```
>
> You'll then add your servers in the `mcpServers` key. The MCP UI elements will only show up in Claude for Desktop if at least one server is properly configured.
>
> In this case, we'll add our single weather server like so:
>
> ```json macOS/Linux theme={null}
> {
>   "mcpServers": {
>     "weather": {
>       "command": "uv",
>       "args": [
>         "--directory",
>         "/ABSOLUTE/PATH/TO/PARENT/FOLDER/weather",
>         "run",
>         "weather.py"
>       ]
>     }
>   }
> }
> ```
>
> ```json Windows theme={null}
> {
>   "mcpServers": {
>     "weather": {
>       "command": "uv",
>       "args": [
>         "--directory",
>         "C:\\ABSOLUTE\\PATH\\TO\\PARENT\\FOLDER\\weather",
>         "run",
>         "weather.py"
>       ]
>     }
>   }
> }
> ```
>
> > [!WARNING]
> >
> > You may need to put the full path to the `uv` executable in the `command` field. You can get this by running `which uv` on macOS/Linux or `where.exe uv` on Windows.
>
> > [!NOTE]
> >
> > Make sure you pass in the absolute path to your server. You can get this from the project directory by running `pwd` on macOS/Linux or in PowerShell, or `cd` in Windows Command Prompt. On Windows, remember to use double backslashes (`\\`) or forward slashes (`/`) in the JSON path.
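>
> If you'd rather not type the paths by hand, a short script can print the configuration for you. This is a sketch that assumes you run it from the `weather` project directory; `desktop_config` is a hypothetical helper.
>
> ```python theme={null}
> import json
> import shutil
> from pathlib import Path
>
>
> # Hypothetical helper that builds the JSON for the weather server.
> def desktop_config(project_dir: str, uv_path: str) -> str:
>     config = {
>         "mcpServers": {
>             "weather": {
>                 "command": uv_path,
>                 "args": ["--directory", project_dir, "run", "weather.py"],
>             }
>         }
>     }
>     # json.dumps doubles the backslashes in Windows paths.
>     return json.dumps(config, indent=2)
>
>
> if __name__ == "__main__":
>     # Assumption: the current directory is the weather project.
>     project_dir = str(Path.cwd().resolve())
>     # Use the full path to uv if it's on PATH, else the bare command.
>     uv_path = shutil.which("uv") or "uv"
>     print(desktop_config(project_dir, uv_path))
> ```
>
> If your configuration file already lists other servers, copy only the `weather` entry into the existing `mcpServers` object.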
>
> This configuration tells Claude for Desktop that:
>
> 1. There's an MCP server named "weather"
> 2. It should launch the server by running `uv --directory /ABSOLUTE/PATH/TO/PARENT/FOLDER/weather run weather.py`
>
> Save the file, and restart **Claude for Desktop**.

> [tab] TypeScript
>
> Let's get started with building our weather server! [You can find the complete code for what we'll be building here.](https://github.com/modelcontextprotocol/quickstart-resources/tree/main/weather-server-typescript)
>
> ### Prerequisite knowledge
>
> This quickstart assumes you have familiarity with:
>
> * TypeScript
> * LLMs like Claude
>
> ### Logging in MCP Servers
>
> When implementing MCP servers, be careful about how you handle logging:
>
> **For STDIO-based servers:** Never use `console.log()`, as it writes to standard output (stdout) by default. Writing to stdout will corrupt the JSON-RPC messages and break your server.
>
> **For HTTP-based servers:** Standard output logging is fine since it doesn't interfere with HTTP responses.
>
> ### Best Practices
>
> * Use `console.error()`, which writes to stderr, or a logging library that writes to stderr or files.
>
> ### Quick Examples
>
> ```javascript theme={null}
> // ❌ Bad (STDIO)
> console.log("Server started");
>
> // ✅ Good (STDIO)
> console.error("Server started"); // stderr is safe
> ```
>
> ### System requirements
>
> * Node.js 24 or higher installed.
> * You must use the [TypeScript MCP SDK](https://github.com/modelcontextprotocol/typescript-sdk) 2.0.0 or higher (see the [SDK documentation](https://ts.sdk.modelcontextprotocol.io/v2/)).
>
> ### Set up your environment
>
> First, let's install Node.js and npm if you haven't already. You can download them from [nodejs.org](https://nodejs.org/).
> Verify your Node.js installation:
>
> ```bash theme={null}
> node --version
> npm --version
> ```
>
> Now, let's create and set up our project:
>
> ```bash macOS/Linux theme={null}
> # Create a new directory for our project
> mkdir weather
> cd weather
>
> # Initialize a new npm project
> npm init -y
>
> # Install dependencies
> npm install @modelcontextprotocol/server zod
> npm install -D @types/node typescript
>
> # Create our files
> mkdir src
> touch src/index.ts
> ```
>
> ```powershell Windows theme={null}
> # Create a new directory for our project
> md weather
> cd weather
>
> # Initialize a new npm project
> npm init -y
>
> # Install dependencies
> npm install @modelcontextprotocol/server zod
> npm install -D @types/node typescript
>
> # Create our files
> md src
> new-item src\index.ts
> ```
>
> Add these fields to your `package.json`, including `"type": "module"` and a build script. Keep the fields npm already created, such as `dependencies`:
>
> ```json package.json theme={null}
> {
>   "type": "module",
>   "bin": {
>     "weather": "./build/index.js"
>   },
>   "scripts": {
>     "build": "tsc && node -e \"require('fs').chmodSync('build/index.js', '755')\""
>   },
>   "files": ["build"]
> }
> ```
>
> Create a `tsconfig.json` in the root of your project:
>
> ```json tsconfig.json theme={null}
> {
>   "compilerOptions": {
>     "target": "ES2022",
>     "module": "Node16",
>     "moduleResolution": "Node16",
>     "types": ["node"],
>     "outDir": "./build",
>     "rootDir": "./src",
>     "strict": true,
>     "esModuleInterop": true,
>     "skipLibCheck": true,
>     "forceConsistentCasingInFileNames": true
>   },
>   "include": ["src/**/*"],
>   "exclude": ["node_modules"]
> }
> ```
>
> Now let's dive into building your server.
>
> ## Building your server
>
> ### Importing packages and setting up constants
>
> Add these to the top of your `src/index.ts`:
>
> ```typescript theme={null}
> import { McpServer } from "@modelcontextprotocol/server";
> import { serveStdio } from "@modelcontextprotocol/server/stdio";
> import * as z from "zod/v4";
>
> const NWS_API_BASE = "https://api.weather.gov";
> const USER_AGENT = "weather-app/1.0";
> ```
>
> ### Requesting weather data
>
> Next, let's add a helper function that queries the National Weather Service API, and the types of the responses we use:
>
> ```typescript theme={null}
> // Helper function for making NWS API requests
> async function makeNWSRequest<T>(url: string): Promise<T | null> {
>   const headers = {
>     "User-Agent": USER_AGENT,
>     Accept: "application/geo+json",
>   };
>
>   try {
>     const response = await fetch(url, {
>       headers,
>       signal: AbortSignal.timeout(30_000),
>     });
>     if (!response.ok) {
>       throw new Error(`HTTP error! status: ${response.status}`);
>     }
>     return (await response.json()) as T;
>   } catch (error) {
>     console.error("Error making NWS request:", error);
>     return null;
>   }
> }
>
> interface AlertFeature {
>   properties: {
>     event?: string;
>     areaDesc?: string;
>     severity?: string;
>     description?: string;
>     instruction?: string;
>   };
> }
>
> interface ForecastPeriod {
>   name?: string;
>   temperature: number;
>   temperatureUnit?: string;
>   windSpeed?: string;
>   windDirection?: string;
>   detailedForecast?: string;
> }
>
> interface AlertsResponse {
>   features: AlertFeature[];
> }
>
> interface PointsResponse {
>   properties: {
>     forecast?: string;
>   };
> }
>
> interface ForecastResponse {
>   properties: {
>     periods: ForecastPeriod[];
>   };
> }
> ```
>
> ### Output schemas
>
> Now let's define the data our tools return:
>
> ```typescript theme={null}
> /** The output schema of `get_alerts`. */
> const alertsOutputSchema = z.object({
>   alerts: z
>     .array(
>       z.object({
>         event: z.string().describe("The kind of weather event"),
>         area: z.string().describe("The area the alert covers"),
>         severity: z.string().describe("How severe the event is"),
>         description: z.string().describe("What is happening"),
>         instructions: z.string().describe("What people in the area should do"),
>       }),
>     )
>     .describe("Active alerts, empty if there are none"),
> });
>
> /** The output schema of `get_forecast`. */
> const forecastOutputSchema = z.object({
>   latitude: z.number().describe("Latitude the forecast is for"),
>   longitude: z.number().describe("Longitude the forecast is for"),
>   periods: z
>     .array(
>       z.object({
>         name: z.string(),
>         temperature: z.number().int(),
>         temperature_unit: z.string(),
>         wind_speed: z.string(),
>         wind_direction: z.string(),
>         detailed_forecast: z.string(),
>       }),
>     )
>     .describe("The forecast periods, soonest first"),
> });
>
> type Alert = z.infer<typeof alertsOutputSchema>["alerts"][number];
> type Forecast = z.infer<typeof forecastOutputSchema>;
> ```
>
> An output schema tells clients what shape of data to expect, and each `describe()` explains a field to whoever reads the schema. `z.infer` derives the TypeScript types from the schemas, so the compiler checks that your code returns matching data.
>
> `get_alerts` wraps its list in an object because clients that use protocol version 2025-11-25 or earlier only accept an object at the top level of an output schema.
>
> ### Formatting helpers
>
> Let's also add helper functions that turn the data into text for the model:
>
> ```typescript theme={null}
> // Format alert data for the model to read
> function formatAlert(alert: Alert): string {
>   return [
>     `Event: ${alert.event}`,
>     `Area: ${alert.area}`,
>     `Severity: ${alert.severity}`,
>     `Description: ${alert.description}`,
>     `Instructions: ${alert.instructions}`,
>   ].join("\n");
> }
>
> function formatPeriod(period: Forecast["periods"][number]): string {
>   return [
>     `${period.name}:`,
>     `Temperature: ${period.temperature}°${period.temperature_unit}`,
>     `Wind: ${period.wind_speed} ${period.wind_direction}`,
>     `Forecast: ${period.detailed_forecast}`,
>   ].join("\n");
> }
> ```
>
> ### Implementing tool execution
>
> Each tool has a handler function that runs its logic when a client calls it. First, add the annotations that both tools share:
>
> ```typescript theme={null}
> // Hints for hosts: both tools only read data, and they read it from an outside
> // service (the NWS API).
> const weatherToolAnnotations = {
>   readOnlyHint: true,
>   destructiveHint: false,
>   idempotentHint: true,
>   openWorldHint: true,
> };
> ```
>
> [Annotations](/specification/2026-07-28/schema#toolannotations) tell a host that the tools only read data, and that the data comes from an outside service, so a host can, for example, run them without asking the user to confirm each call. Annotations are hints, not guarantees: a host should rely on them only for servers it trusts.
>
> Then add a `buildServer()` function that creates the server instance and registers both tools on it:
>
> ```typescript theme={null}
> function buildServer(): McpServer {
>   const server = new McpServer({
>     name: "weather",
>     version: "1.0.0",
>   });
>
>   server.registerTool(
>     "get_alerts",
>     {
>       title: "Get Weather Alerts",
>       annotations: weatherToolAnnotations,
>       description: "Get weather alerts for a US state.",
>       inputSchema: z.object({
>         state: z
>           .string()
>           .length(2)
>           .describe("Two-letter US state code (e.g. CA, NY)"),
>       }),
>       outputSchema: alertsOutputSchema,
>     },
>     async ({ state }) => {
>       const stateCode = state.toUpperCase();
>       const alertsUrl = `${NWS_API_BASE}/alerts/active/area/${stateCode}`;
>       const alertsData = await makeNWSRequest<AlertsResponse>(alertsUrl);
>
>       if (!alertsData) {
>         throw new Error(`Unable to fetch alerts for ${stateCode}.`);
>       }
>
>       // No alerts is an empty list, not an error.
>       // NWS sends these fields as explicit nulls rather than omitting them;
>       // `??` supplies the fallback for both null and undefined.
>       const alerts: Alert[] = (alertsData.features ?? []).map((feature) => ({
>         event: feature.properties.event ?? "Unknown",
>         area: feature.properties.areaDesc ?? "Unknown",
>         severity: feature.properties.severity ?? "Unknown",
>         description:
>           feature.properties.description ?? "No description available",
>         instructions:
>           feature.properties.instruction ?? "No specific instructions provided",
>       }));
>
>       const text =
>         alerts.length === 0
>           ? `No active alerts for ${stateCode}.`
>           : alerts.map(formatAlert).join("\n---\n");
>
>       return {
>         content: [{ type: "text", text }],
>         structuredContent: { alerts },
>       };
>     },
>   );
>
>   server.registerTool(
>     "get_forecast",
>     {
>       title: "Get Weather Forecast",
>       annotations: weatherToolAnnotations,
>       description: "Get weather forecast for a location.",
>       inputSchema: z.object({
>         latitude: z
>           .number()
>           .min(-90)
>           .max(90)
>           .describe("Latitude of the location"),
>         longitude: z
>           .number()
>           .min(-180)
>           .max(180)
>           .describe("Longitude of the location"),
>       }),
>       outputSchema: forecastOutputSchema,
>     },
>     async ({ latitude, longitude }) => {
>       // Get grid point data
>       const pointsUrl = `${NWS_API_BASE}/points/${latitude.toFixed(4)},${longitude.toFixed(4)}`;
>       const pointsData = await makeNWSRequest<PointsResponse>(pointsUrl);
>
>       const forecastUrl = pointsData?.properties?.forecast;
>       if (!forecastUrl) {
>         throw new Error("Unable to fetch forecast data for this location.");
>       }
>
>       // Get forecast data
>       const forecastData = await makeNWSRequest<ForecastResponse>(forecastUrl);
>       if (!forecastData) {
>         throw new Error("Unable to fetch detailed forecast.");
>       }
>
>       const rawPeriods = forecastData.properties?.periods ?? [];
>       if (rawPeriods.length === 0) {
>         throw new Error("No forecast periods available.");
>       }
>
>       const forecast: Forecast = {
>         latitude,
>         longitude,
>         // Only show the next 5 periods.
>         periods: rawPeriods.slice(0, 5).map((period) => ({
>           name: period.name ?? "Unknown",
>           temperature: period.temperature,
>           temperature_unit: period.temperatureUnit ?? "F",
>           wind_speed: period.windSpeed ?? "Unknown",
>           wind_direction: period.windDirection ?? "Unknown",
>           detailed_forecast: period.detailedForecast ?? "No forecast available",
>         })),
>       };
>
>       const text = forecast.periods.map(formatPeriod).join("\n---\n");
>
>       return { content: [{ type: "text", text }], structuredContent: forecast };
>     },
>   );
>
>   return server;
> }
> ```
>
> Each tool returns its result in two forms:
>
> * `content` holds text for the model to read.
> * `structuredContent` holds the same data as JSON that matches the tool's output schema, for applications to use directly. See [Structured Content](/specification/2026-07-28/server/tools#structured-content) in the specification.
>
> The constraints in each `inputSchema`, such as `.min(-90)`, become part of the schema that clients see, and the SDK rejects a call that breaks them before your code runs.
>
> When a request to the weather service fails, the tool throws an error. The client receives it as a tool result marked as an error, so the model can see what went wrong.
>
> ### Running the server
>
> Finally, run the server over stdio:
>
> ```typescript theme={null}
> // One factory serves both protocol eras.
> serveStdio(buildServer, {
>   onerror: (error) => {
>     console.error("Weather MCP Server error:", error);
>   },
> });
> console.error("Weather MCP Server running on stdio");
> ```
>
> `serveStdio` negotiates the protocol revision with each client, so the same server answers both 2026-07-28 clients and clients that still open with the 2025-era `initialize` handshake. It calls `buildServer()` whenever it needs an instance, including once for a `server/discover` probe whose instance is discarded if the client falls back to `initialize`. That is why the factory returns a new `McpServer` on every call. Wiring the server by hand with `server.connect(new StdioServerTransport())` still compiles, but a server started that way only serves 2025-era clients.
>
> Your server is complete! Run `npm run build` to compile it. The host launches the compiled `build/index.js`, so the server won't connect until you build it, and you need to rebuild after every change.
>
> To check that the server answers 2026-07-28 clients, list its tools with the [Inspector CLI](/docs/2026-07-28/tools/inspector/cli) in the `modern` [protocol era](/docs/2026-07-28/tools/inspector/protocol-eras):
>
> ```bash theme={null}
> npx @modelcontextprotocol/inspector --cli node build/index.js --protocol-era modern --method tools/list
> ```
>
> The flag matters because the Inspector defaults to the `legacy` era, which only exercises the 2025-era handshake. To check that older clients are served too, run the same command once more with `--protocol-era legacy`. Both runs list `get_alerts` and `get_forecast`.
>
> Let's now test your server from an existing MCP host, Claude for Desktop.
>
> ## Testing your server with Claude for Desktop
>
> First, make sure you have Claude for Desktop installed. [You can install the latest version here.](https://claude.ai/download) If you already have Claude for Desktop, **make sure it's updated to the latest version.**
>
> Next, configure Claude for Desktop for the MCP servers you want to use. Open its configuration file, `claude_desktop_config.json`, in a text editor, and create the file if it doesn't exist. On macOS it lives at `~/Library/Application Support/Claude/claude_desktop_config.json`; the location differs on Linux and Windows.
>
> For example, if you have [VS Code](https://code.visualstudio.com/) installed:
>
> ```bash Linux theme={null}
> code ~/.config/Claude/claude_desktop_config.json
> ```
>
> ```bash macOS theme={null}
> code ~/Library/Application\ Support/Claude/claude_desktop_config.json
> ```
>
> ```powershell Windows theme={null}
> code $env:AppData\Claude\claude_desktop_config.json
> ```
>
> You'll then add your servers under the `mcpServers` key. The MCP UI elements will only show up in Claude for Desktop if at least one server is properly configured.
>
> In this case, we'll add our single weather server like so:
>
> ```json macOS/Linux theme={null}
> {
>   "mcpServers": {
>     "weather": {
>       "command": "node",
>       "args": ["/ABSOLUTE/PATH/TO/PARENT/FOLDER/weather/build/index.js"]
>     }
>   }
> }
> ```
>
> ```json Windows theme={null}
> {
>   "mcpServers": {
>     "weather": {
>       "command": "node",
>       "args": [
>         "C:\\ABSOLUTE\\PATH\\TO\\PARENT\\FOLDER\\weather\\build\\index.js"
>       ]
>     }
>   }
> }
> ```
>
> > [!WARNING]
> >
> > You may need to put the full path to the `node` executable in the `command` field. You can get this by running `which node` on macOS/Linux or `where.exe node` on Windows.
>
> > [!NOTE]
> >
> > Make sure you pass in the absolute path to your server. You can get this by running `pwd` on macOS/Linux or `cd` on Windows Command Prompt. On Windows, remember to use double backslashes (`\\`) or forward slashes (`/`) in the JSON path.
>
> This configuration tells Claude for Desktop:
>
> 1. There's an MCP server named "weather"
> 2. To launch it by running `node /ABSOLUTE/PATH/TO/PARENT/FOLDER/weather/build/index.js`
>
> Save the file, and restart **Claude for Desktop**.

> [tab] C#
>
> Let's get started with building our weather server! [You can find the complete code for what we'll be building here.](https://github.com/modelcontextprotocol/csharp-sdk/tree/main/samples/QuickstartWeatherServer)
>
> ### Prerequisite knowledge
>
> This quickstart assumes you have familiarity with:
>
> * C#
> * LLMs like Claude
> * .NET 10 or higher
>
> ### Logging in MCP Servers
>
> When implementing MCP servers, be careful about how you handle logging:
>
> **For STDIO-based servers:** Never use `Console.WriteLine()` or `Console.Write()`, as they write to standard output (stdout). Writing to stdout will corrupt the JSON-RPC messages and break your server.
>
> **For HTTP-based servers:** Standard output logging is fine since it doesn't interfere with HTTP responses.
>
> ### Best Practices
>
> * Use a logging library that writes to stderr or files.
>
> ### System requirements
>
> * [.NET 10 SDK](https://dotnet.microsoft.com/download/dotnet/10.0) or higher installed.
>
> ### Set up your environment
>
> First, let's install `dotnet` if you haven't already. You can download it from the [official Microsoft .NET website](https://dotnet.microsoft.com/download/). Verify your `dotnet` installation:
>
> ```bash theme={null}
> dotnet --version
> ```
>
> Now, let's create and set up your project:
>
> ```bash macOS/Linux theme={null}
> # Create a new directory for our project
> mkdir weather
> cd weather
> # Initialize a new C# project
> dotnet new console
> ```
>
> ```powershell Windows theme={null}
> # Create a new directory for our project
> mkdir weather
> cd weather
> # Initialize a new C# project
> dotnet new console
> ```
>
> Running `dotnet new console` creates a new C# project, which you can open in your favorite IDE, such as [Visual Studio](https://visualstudio.microsoft.com/) or [Rider](https://www.jetbrains.com/rider/). Alternatively, you can create a C# application using the [Visual Studio project wizard](https://learn.microsoft.com/en-us/visualstudio/get-started/csharp/tutorial-console?view=vs-2022).
>
> After creating the project, add the NuGet packages for the Model Context Protocol SDK and .NET hosting:
>
> ```bash theme={null}
> # Add the Model Context Protocol SDK NuGet package
> dotnet add package ModelContextProtocol
> # Add the .NET Hosting NuGet package
> dotnet add package Microsoft.Extensions.Hosting
> ```
>
> Now let's dive into building your server.
>
> ## Building your server
>
> Open the `Program.cs` file in your project and replace its contents with the following code:
>
> ```csharp theme={null}
> using Microsoft.Extensions.DependencyInjection;
> using Microsoft.Extensions.Hosting;
> using ModelContextProtocol;
> using System.Net.Http.Headers;
>
> var builder = Host.CreateEmptyApplicationBuilder(settings: null);
>
> builder.Services.AddMcpServer()
>     .WithStdioServerTransport()
>     .WithToolsFromAssembly();
>
> builder.Services.AddSingleton(_ =>
> {
>     var client = new HttpClient() { BaseAddress = new Uri("https://api.weather.gov") };
>     client.DefaultRequestHeaders.UserAgent.Add(new ProductInfoHeaderValue("weather-tool", "1.0"));
>     return client;
> });
>
> var app = builder.Build();
>
> await app.RunAsync();
> ```
>
> > [!NOTE]
> >
> > When creating the `ApplicationHostBuilder`, ensure you use `CreateEmptyApplicationBuilder` instead of `CreateDefaultBuilder`. This ensures that the server does not write any additional messages to the console. This is only necessary for servers using STDIO transport.
>
> This code sets up a basic console application that uses the Model Context Protocol SDK to create an MCP server with standard I/O transport.
>
> ### Weather API helper functions
>
> Create an extension class for `HttpClient` that simplifies fetching and parsing JSON responses:
>
> ```csharp theme={null}
> using System.Text.Json;
>
> internal static class HttpClientExt
> {
>     public static async Task<JsonDocument> ReadJsonDocumentAsync(this HttpClient client, string requestUri)
>     {
>         using var response = await client.GetAsync(requestUri);
>         response.EnsureSuccessStatusCode();
>         return await JsonDocument.ParseAsync(await response.Content.ReadAsStreamAsync());
>     }
> }
> ```
>
> Next, define a class with the tool execution handlers for querying and converting responses from the National Weather Service API:
>
> ```csharp theme={null}
> using ModelContextProtocol.Server;
> using System.ComponentModel;
> using System.Globalization;
> using System.Text.Json;
>
> namespace QuickstartWeatherServer.Tools;
>
> [McpServerToolType]
> public static class WeatherTools
> {
>     [McpServerTool, Description("Get weather alerts for a US state code.")]
>     public static async Task<string> GetAlerts(
>         HttpClient client,
>         [Description("The US state code to get alerts for.")] string state)
>     {
>         using var jsonDocument = await client.ReadJsonDocumentAsync($"/alerts/active/area/{state.ToUpperInvariant()}");
>         var jsonElement = jsonDocument.RootElement;
>         var alerts = jsonElement.GetProperty("features").EnumerateArray();
>
>         if (!alerts.Any())
>         {
>             return "No active alerts for this state.";
>         }
>
>         return string.Join("\n--\n", alerts.Select(alert =>
>         {
>             JsonElement properties = alert.GetProperty("properties");
>             return $"""
>                     Event: {properties.GetProperty("event").GetString()}
>                     Area: {properties.GetProperty("areaDesc").GetString()}
>                     Severity: {properties.GetProperty("severity").GetString()}
>                     Description: {properties.GetProperty("description").GetString()}
>                     Instruction: {properties.GetProperty("instruction").GetString()}
>                     """;
>         }));
>     }
>
>     [McpServerTool, Description("Get weather forecast for a location.")]
>     public static async Task<string> GetForecast(
>         HttpClient client,
>         [Description("Latitude of the location.")] double latitude,
>         [Description("Longitude of the location.")] double longitude)
>     {
>         var pointUrl = string.Create(CultureInfo.InvariantCulture, $"/points/{latitude},{longitude}");
>         using var jsonDocument = await client.ReadJsonDocumentAsync(pointUrl);
>         var forecastUrl = jsonDocument.RootElement.GetProperty("properties").GetProperty("forecast").GetString()
>             ?? throw new Exception($"No forecast URL provided by {client.BaseAddress}points/{latitude},{longitude}");
>
>         using var forecastDocument = await client.ReadJsonDocumentAsync(forecastUrl);
>         var periods = forecastDocument.RootElement.GetProperty("properties").GetProperty("periods").EnumerateArray();
>
>         return string.Join("\n---\n", periods.Select(period => $"""
>                 {period.GetProperty("name").GetString()}
>                 Temperature: {period.GetProperty("temperature").GetInt32()}°F
>                 Wind: {period.GetProperty("windSpeed").GetString()} {period.GetProperty("windDirection").GetString()}
>                 Forecast: {period.GetProperty("detailedForecast").GetString()}
>                 """));
>     }
> }
> ```
>
> ### Running the server
>
> Finally, run the server using the following command:
>
> ```bash theme={null}
> dotnet run
> ```
>
> This will start the server and listen for incoming requests on standard input/output.
>
> ## Testing your server with Claude for Desktop
>
> First, make sure you have Claude for Desktop installed. [You can install the latest version here.](https://claude.ai/download) If you already have Claude for Desktop, **make sure it's updated to the latest version.**
>
> We'll need to configure Claude for Desktop for whichever MCP servers you want to use. To do this, open your Claude for Desktop configuration file in a text editor, and create it if it doesn't exist. On macOS, the file is at `~/Library/Application Support/Claude/claude_desktop_config.json`; the Linux and Windows paths appear in the commands below.
>
> For example, if you have [VS Code](https://code.visualstudio.com/) installed:
>
> ```bash Linux theme={null}
> code ~/.config/Claude/claude_desktop_config.json
> ```
>
> ```bash macOS theme={null}
> code ~/Library/Application\ Support/Claude/claude_desktop_config.json
> ```
>
> ```powershell Windows theme={null}
> code $env:AppData\Claude\claude_desktop_config.json
> ```
>
> You'll then add your servers under the `mcpServers` key. The MCP UI elements will only show up in Claude for Desktop if at least one server is properly configured.
>
> In this case, we'll add our single weather server like so:
>
> ```json macOS/Linux theme={null}
> {
>   "mcpServers": {
>     "weather": {
>       "command": "dotnet",
>       "args": ["run", "--project", "/ABSOLUTE/PATH/TO/PROJECT", "--no-build"]
>     }
>   }
> }
> ```
>
> ```json Windows theme={null}
> {
>   "mcpServers": {
>     "weather": {
>       "command": "dotnet",
>       "args": [
>         "run",
>         "--project",
>         "C:\\ABSOLUTE\\PATH\\TO\\PROJECT",
>         "--no-build"
>       ]
>     }
>   }
> }
> ```
>
> This tells Claude for Desktop:
>
> 1. There's an MCP server named "weather"
> 2. To launch it by running `dotnet run --project /ABSOLUTE/PATH/TO/PROJECT --no-build`
>
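> Because `--no-build` skips compilation, make sure the project has been built (with `dotnet build` or `dotnet run`) before Claude for Desktop launches it. Save the file, and restart **Claude for Desktop**.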

> [tab] Ruby
>
> Let's get started with building our weather server! [You can find the complete code for what we'll be building here.](https://github.com/modelcontextprotocol/quickstart-resources/tree/main/weather-server-ruby)
>
> ### Prerequisite knowledge
>
> This quickstart assumes you have familiarity with:
>
> * Ruby
> * LLMs like Claude
>
> ### Logging in MCP Servers
>
> When implementing MCP servers, be careful about how you handle logging:
>
> **For STDIO-based servers:** Never use `puts` or `print`, as they write to standard output (stdout) by default. Writing to stdout will corrupt the JSON-RPC messages and break your server.
>
> **For HTTP-based servers:** Standard output logging is fine since it doesn't interfere with HTTP responses.
>
> ### Best Practices
>
> * Use a logging library that writes to stderr or files.
>
> ### Quick Examples
>
> ```ruby theme={null}
> # ❌ Bad (STDIO)
> puts "Processing request"
>
> # ✅ Good (STDIO)
> require "logger"
> logger = Logger.new($stderr)
> logger.info("Processing request")
> ```
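>
> To see why a stray `puts` matters, here is a minimal sketch of the client's side of the connection. The STDIO transport sends one JSON-RPC message per line, so a plain log line on stdout is not valid input. The `parse_stdout` helper is hypothetical and only stands in for a real client's reader.
>
> ```ruby theme={null}
> require "json"
>
> # Hypothetical helper: treats every stdout line as one JSON-RPC message.
> def parse_stdout(output)
>   output.each_line.map { |line| JSON.parse(line) }
> end
>
> message = JSON.generate({ jsonrpc: "2.0", id: 1, result: {} })
>
> # Only protocol messages on stdout: every line parses.
> parse_stdout("#{message}\n")
>
> # A log line mixed into stdout: the first line is not JSON, so parsing fails.
> begin
>   parse_stdout("Processing request\n#{message}\n")
> rescue JSON::ParserError => e
>   warn "Could not parse stdout: #{e.class}" # warn writes to stderr
> end
> ```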
>
> ### System requirements
>
> * Ruby 3.4 or higher installed.
> * You must use the [Ruby MCP SDK](https://github.com/modelcontextprotocol/ruby-sdk) 1.6.0 or higher (see the [SDK documentation](https://ruby.sdk.modelcontextprotocol.io/)).
>
> ### Set up your environment
>
> First, let's make sure you have Ruby installed. You can check by running:
>
> ```bash theme={null}
> ruby --version
> ```
>
> Now, let's create and set up our project:
>
> ```bash macOS/Linux theme={null}
> # Create a new directory for our project
> mkdir weather
> cd weather
>
> # Create a Gemfile
> bundle init
>
> # Add the MCP SDK dependency
> bundle add mcp
>
> # Create our server file
> touch weather.rb
> ```
>
> ```powershell Windows theme={null}
> # Create a new directory for our project
> mkdir weather
> cd weather
>
> # Create a Gemfile
> bundle init
>
> # Add the MCP SDK dependency
> bundle add mcp
>
> # Create our server file
> new-item weather.rb
> ```
>
> Now let's dive into building your server.
>
> ## Building your server
>
> ### Importing packages and setting up constants
>
> Open `weather.rb` and add these requires and constants at the top:
>
> ```ruby theme={null}
> require "json"
> require "mcp"
> require "net/http"
> require "uri"
>
> NWS_API_BASE = "https://api.weather.gov"
> USER_AGENT = "weather-app/1.0"
>
> # Hints for hosts: both tools only read data, and they read it from an outside
> # service (the NWS API). The gem sends all four hints, so set each one
> # explicitly: its defaults (destructive, not idempotent) suit a tool that writes.
> WEATHER_TOOL_ANNOTATIONS = {
>   read_only_hint: true,
>   destructive_hint: false,
>   idempotent_hint: true,
>   open_world_hint: true
> }.freeze
> ```
>
> The `mcp` gem provides the Model Context Protocol SDK for Ruby, with classes for server implementation and stdio transport.
>
> `WEATHER_TOOL_ANNOTATIONS` holds the [annotations](/specification/2026-07-28/schema#toolannotations) that both tools share. They tell a host that the tools only read data, and that the data comes from an outside service, so a host can, for example, run them without asking the user to confirm each call. Annotations are hints, not guarantees: a host should rely on them only for servers it trusts.
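>
> As a rough sketch of how a host might act on these hints, the function below skips confirmation only for read-only tools on trusted servers. The `confirmation_required?` policy is hypothetical, and each host decides this for itself. The keys use the camelCase names that annotations have on the wire, such as `readOnlyHint`.
>
> ```ruby theme={null}
> # Hypothetical host-side policy, not part of the mcp gem.
> def confirmation_required?(annotations, trusted_server:)
>   # Hints from an untrusted server prove nothing, so always ask the user.
>   return true unless trusted_server
>
>   # A missing readOnlyHint is treated as false: the tool may write.
>   !annotations.fetch("readOnlyHint", false)
> end
>
> weather_hints = { "readOnlyHint" => true, "openWorldHint" => true }
>
> confirmation_required?(weather_hints, trusted_server: true)  # => false
> confirmation_required?(weather_hints, trusted_server: false) # => true
> confirmation_required?({}, trusted_server: true)             # => true
> ```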
>
> ### Helper methods
>
> Next, let's add helper methods for querying the National Weather Service API, formatting alerts and reporting errors:
>
> ```ruby theme={null}
> module HelperMethods
>   def make_nws_request(url)
>     uri = URI(url)
>     request = Net::HTTP::Get.new(uri)
>     request["User-Agent"] = USER_AGENT
>     request["Accept"] = "application/geo+json"
>
>     response = Net::HTTP.start(uri.hostname, uri.port, use_ssl: true, read_timeout: 30) do |http|
>       http.request(request)
>     end
>     return unless response.is_a?(Net::HTTPSuccess)
>
>     JSON.parse(response.body)
>   rescue StandardError
>     nil
>   end
>
>   def format_alert(alert)
>     <<~ALERT.chomp
>       Event: #{alert[:event]}
>       Area: #{alert[:area]}
>       Severity: #{alert[:severity]}
>       Description: #{alert[:description]}
>       Instructions: #{alert[:instructions]}
>     ALERT
>   end
>
>   # A tool that declares an output schema MUST return conforming structured
>   # content, so a failure path has to be an error result rather than a bare
>   # text one. Error results are exempt from output schema validation.
>   def error_response(text)
>     MCP::Tool::Response.new([{ type: "text", text: text }], error: true)
>   end
> end
> ```
>
> ### Implementing tool execution
>
> Now let's define our tool classes. Each tool subclasses `MCP::Tool`, describes itself with class-level declarations, and implements its logic in a `call` class method. Let's start with `get_alerts`:
>
> ```ruby theme={null}
> class GetAlerts < MCP::Tool
>   extend HelperMethods
>
>   tool_name "get_alerts"
>   title "Get Weather Alerts"
>   description "Get weather alerts for a US state."
>   annotations(**WEATHER_TOOL_ANNOTATIONS)
>   input_schema(
>     properties: {
>       state: {
>         type: "string",
>         minLength: 2,
>         maxLength: 2,
>         description: "Two-letter US state code (e.g. CA, NY)"
>       }
>     },
>     required: ["state"]
>   )
>
>   output_schema(
>     properties: {
>       alerts: {
>         type: "array",
>         description: "Active alerts, empty if there are none",
>         items: {
>           type: "object",
>           properties: {
>             event: { type: "string", description: "The kind of weather event" },
>             area: { type: "string", description: "The area the alert covers" },
>             severity: { type: "string", description: "How severe the event is" },
>             description: { type: "string", description: "What is happening" },
>             instructions: { type: "string", description: "What people in the area should do" }
>           },
>           required: ["event", "area", "severity", "description", "instructions"]
>         }
>       }
>     },
>     required: ["alerts"]
>   )
>
>   class << self
>     def call(state:, server_context: nil)
>       state_code = state.upcase
>       data = make_nws_request("#{NWS_API_BASE}/alerts/active/area/#{state_code}")
>       return error_response("Unable to fetch alerts for #{state_code}.") unless data.is_a?(Hash) && data["features"]
>
>       # No alerts is an empty list, not an error.
>       alerts = data["features"].map do |feature|
>         properties = feature["properties"] || {}
>         {
>           event: properties["event"] || "Unknown",
>           area: properties["areaDesc"] || "Unknown",
>           severity: properties["severity"] || "Unknown",
>           description: properties["description"] || "No description available",
>           instructions: properties["instruction"] || "No specific instructions provided"
>         }
>       end
>
>       text = if alerts.empty?
>         "No active alerts for #{state_code}."
>       else
>         alerts.map { |alert| format_alert(alert) }.join("\n---\n")
>       end
>
>       MCP::Tool::Response.new(
>         [{ type: "text", text: text }],
>         structured_content: { alerts: alerts }
>       )
>     end
>   end
> end
> ```
>
> The `output_schema` tells clients what shape of data to expect, and each `description` explains a field to whoever reads the schema. `get_alerts` wraps its list in an object because clients that use protocol version 2025-11-25 or earlier only accept an object at the top level of an output schema.
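>
> The sketch below contrasts the two possible schema shapes. The `accepted_by_older_clients?` check is hypothetical and models only the top-level rule described above, and the item schema is trimmed for brevity.
>
> ```ruby theme={null}
> require "json"
>
> # Hypothetical check: older clients require an object at the top level.
> def accepted_by_older_clients?(schema)
>   schema[:type] == "object"
> end
>
> bare_list = { type: "array", items: { type: "object" } }
> wrapped_list = { type: "object", properties: { alerts: bare_list }, required: ["alerts"] }
>
> accepted_by_older_clients?(bare_list)    # => false
> accepted_by_older_clients?(wrapped_list) # => true
>
> # With the wrapper, "no alerts" is still an object.
> JSON.generate({ alerts: [] }) # => {"alerts":[]}
> ```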
>
> Then add `get_forecast`:
>
> ```ruby theme={null}
> class GetForecast < MCP::Tool
>   extend HelperMethods
>
>   tool_name "get_forecast"
>   title "Get Weather Forecast"
>   description "Get weather forecast for a location."
>   annotations(**WEATHER_TOOL_ANNOTATIONS)
>   input_schema(
>     properties: {
>       latitude: {
>         type: "number",
>         minimum: -90,
>         maximum: 90,
>         description: "Latitude of the location"
>       },
>       longitude: {
>         type: "number",
>         minimum: -180,
>         maximum: 180,
>         description: "Longitude of the location"
>       }
>     },
>     required: ["latitude", "longitude"]
>   )
>
>   output_schema(
>     type: "object",
>     properties: {
>       latitude: { type: "number", description: "Latitude the forecast is for" },
>       longitude: { type: "number", description: "Longitude the forecast is for" },
>       periods: {
>         type: "array",
>         description: "The forecast periods, soonest first",
>         items: {
>           type: "object",
>           properties: {
>             name: { type: "string" },
>             temperature: { type: "integer" },
>             temperature_unit: { type: "string" },
>             wind_speed: { type: "string" },
>             wind_direction: { type: "string" },
>             detailed_forecast: { type: "string" }
>           },
>           required: ["name", "temperature", "temperature_unit", "wind_speed", "wind_direction", "detailed_forecast"]
>         }
>       }
>     },
>     required: ["latitude", "longitude", "periods"]
>   )
>
>   class << self
>     def call(latitude:, longitude:, server_context: nil)
>       # First get the forecast grid endpoint. NWS redirects coordinates with more
>       # than 4 decimal places, so round them.
>       points_data = make_nws_request(format("%s/points/%.4f,%.4f", NWS_API_BASE, latitude, longitude))
>       forecast_url = points_data.dig("properties", "forecast") if points_data.is_a?(Hash)
>       return error_response("Unable to fetch forecast data for this location.") unless forecast_url
>
>       forecast_data = make_nws_request(forecast_url)
>       return error_response("Unable to fetch detailed forecast.") unless forecast_data.is_a?(Hash)
>
>       # Only show the next 5 periods.
>       periods = (forecast_data.dig("properties", "periods") || []).first(5)
>       return error_response("No forecast periods available.") if periods.empty?
>
>       forecast = {
>         latitude: latitude,
>         longitude: longitude,
>         periods: periods.map do |period|
>           {
>             name: period["name"],
>             temperature: period["temperature"],
>             temperature_unit: period["temperatureUnit"],
>             wind_speed: period["windSpeed"],
>             wind_direction: period["windDirection"],
>             detailed_forecast: period["detailedForecast"]
>           }
>         end
>       }
>
>       text = forecast[:periods].map do |period|
>         <<~FORECAST.chomp
>           #{period[:name]}:
>           Temperature: #{period[:temperature]}°#{period[:temperature_unit]}
>           Wind: #{period[:wind_speed]} #{period[:wind_direction]}
>           Forecast: #{period[:detailed_forecast]}
>         FORECAST
>       end.join("\n---\n")
>
>       MCP::Tool::Response.new(
>         [{ type: "text", text: text }],
>         structured_content: forecast
>       )
>     end
>   end
> end
> ```
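>
> The rounding step matters because `Net::HTTP` does not follow redirects on its own: a redirect is not a `Net::HTTPSuccess`, so `make_nws_request` would return `nil`. This small sketch isolates that step, using a hypothetical `points_url` helper and sample coordinates.
>
> ```ruby theme={null}
> require "net/http"
>
> # Hypothetical helper wrapping the same format string that get_forecast uses.
> def points_url(base, latitude, longitude)
>   format("%s/points/%.4f,%.4f", base, latitude, longitude)
> end
>
> points_url("https://api.weather.gov", 38.889484, -77.035278)
> # => "https://api.weather.gov/points/38.8895,-77.0353"
>
> # A 301 response class does not descend from Net::HTTPSuccess.
> Net::HTTPMovedPermanently.ancestors.include?(Net::HTTPSuccess) # => false
> ```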
>
> Each tool returns its result in two forms:
>
> * `content`, the first argument of `MCP::Tool::Response.new`, holds text for the model to read.
> * `structured_content` holds the same data as JSON that matches the tool's output schema, for applications to use directly. See [Structured Content](/specification/2026-07-28/server/tools#structured-content) in the specification.
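>
> The SDK serializes both forms for you, but it can help to see roughly what the client receives. This sketch builds the two fields by hand with a hypothetical `tool_result` helper. On the wire, `structured_content` is named `structuredContent`, and the SDK's actual output may include additional fields.
>
> ```ruby theme={null}
> require "json"
>
> # Hypothetical helper: an approximation of the result body, not the gem's serializer.
> def tool_result(text, structured)
>   {
>     content: [{ type: "text", text: text }], # text for the model
>     structuredContent: structured            # JSON for applications
>   }
> end
>
> JSON.generate(tool_result("No active alerts for CA.", { alerts: [] }))
> # => {"content":[{"type":"text","text":"No active alerts for CA."}],"structuredContent":{"alerts":[]}}
> ```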
>
> The constraints in each `input_schema`, such as `minimum: -90`, become part of the schema that clients see, and the SDK rejects a call that breaks them before your code runs.
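>
> You don't need to write this check yourself, but a simplified sketch shows what the `latitude` constraints accept. The `number_errors` function and its messages are hypothetical and cover only `type`, `minimum`, and `maximum`, not full JSON Schema validation.
>
> ```ruby theme={null}
> LATITUDE_SCHEMA = { type: "number", minimum: -90, maximum: 90 }.freeze
>
> # Hypothetical validator: returns a list of problems, empty if the value is valid.
> def number_errors(value, schema)
>   return ["must be a number"] unless value.is_a?(Numeric)
>
>   errors = []
>   # JSON Schema's minimum and maximum are inclusive bounds.
>   errors << "must be at least #{schema[:minimum]}" if value < schema[:minimum]
>   errors << "must be at most #{schema[:maximum]}" if value > schema[:maximum]
>   errors
> end
>
> number_errors(90, LATITUDE_SCHEMA)     # => []
> number_errors(120.5, LATITUDE_SCHEMA)  # => ["must be at most 90"]
> number_errors("45.0", LATITUDE_SCHEMA) # => ["must be a number"]
> ```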
>
> When a request to the weather service fails, the tool returns `error_response`. The client receives it as a tool result marked as an error, so the model can see what went wrong.
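>
> On the client side, the marker is the result's `isError` field. Here is a minimal sketch of how a client might branch on it. The `describe_result` helper and its "Tool failed" prefix are assumptions for illustration.
>
> ```ruby theme={null}
> require "json"
>
> # Hypothetical client-side helper: joins the text blocks and flags failures.
> def describe_result(json)
>   result = JSON.parse(json)
>   text = result["content"]
>     .select { |block| block["type"] == "text" }
>     .map { |block| block["text"] }
>     .join("\n")
>
>   # A missing isError parses as nil, which counts as success.
>   result["isError"] ? "Tool failed: #{text}" : text
> end
>
> failure = JSON.generate({
>   content: [{ type: "text", text: "Unable to fetch detailed forecast." }],
>   isError: true
> })
> describe_result(failure) # => "Tool failed: Unable to fetch detailed forecast."
> ```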
>
> ### Running the server
>
> Finally, initialize and run the server:
>
> ```ruby theme={null}
> server = MCP::Server.new(
>   name: "weather",
>   version: "1.0.0",
>   tools: [GetAlerts, GetForecast],
>   # The gem otherwise advertises prompts, resources and logging as well.
>   capabilities: { tools: {} }
> )
>
> transport = MCP::Server::Transports::StdioTransport.new(server)
> transport.open
> ```
>
> `capabilities` tells clients what the server offers. This one has only tools, so it lists nothing else.
>
> Your server is complete! Run `bundle exec ruby weather.rb` to start the MCP server, which will listen for messages from MCP hosts.
>
> Let's now test your server from an existing MCP host, Claude for Desktop.
>
> ## Testing your server with Claude for Desktop
>
> First, make sure you have Claude for Desktop installed. [You can install the latest version here.](https://claude.ai/download) If you already have Claude for Desktop, **make sure it's updated to the latest version.**
>
> We'll need to configure Claude for Desktop for whichever MCP servers you want to use. To do this, open your Claude for Desktop configuration file in a text editor, and create it if it doesn't exist. On macOS, the file is at `~/Library/Application Support/Claude/claude_desktop_config.json`; the Linux and Windows paths appear in the commands below.
>
> For example, if you have [VS Code](https://code.visualstudio.com/) installed:
>
> ```bash Linux theme={null}
> code ~/.config/Claude/claude_desktop_config.json
> ```
>
> ```bash macOS theme={null}
> code ~/Library/Application\ Support/Claude/claude_desktop_config.json
> ```
>
> ```powershell Windows theme={null}
> code $env:AppData\Claude\claude_desktop_config.json
> ```
>
> You'll then add your servers under the `mcpServers` key. The MCP UI elements will only show up in Claude for Desktop if at least one server is properly configured.
>
> In this case, we'll add our single weather server like so:
>
> ```json macOS/Linux theme={null}
> {
>   "mcpServers": {
>     "weather": {
>       "command": "bundle",
>       "args": ["exec", "ruby", "weather.rb"],
>       "cwd": "/ABSOLUTE/PATH/TO/PARENT/FOLDER/weather"
>     }
>   }
> }
> ```
>
> ```json Windows theme={null}
> {
>   "mcpServers": {
>     "weather": {
>       "command": "bundle",
>       "args": ["exec", "ruby", "weather.rb"],
>       "cwd": "C:\\ABSOLUTE\\PATH\\TO\\PARENT\\FOLDER\\weather"
>     }
>   }
> }
> ```
>
> > [!NOTE]
> >
> > Make sure you pass in the absolute path to your project directory in the `cwd` field. You can get this by running `pwd` on macOS/Linux or `cd` on Windows Command Prompt from your project directory. On Windows, remember to use double backslashes (`\\`) or forward slashes (`/`) in the JSON path.
>
> This configuration tells Claude for Desktop:
>
> 1. There's an MCP server named "weather"
> 2. To launch it by running `bundle exec ruby weather.rb` in the specified directory
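>
> If you'd rather not type and escape the path by hand, a throwaway script along these lines can print the entry for you. The `weather_config` helper is hypothetical, and the sketch assumes you run it from your project directory, separately from the server.
>
> ```ruby theme={null}
> require "json"
>
> # Hypothetical helper: builds the same "weather" entry shown above.
> # The JSON generator escapes any backslashes in Windows paths.
> def weather_config(project_dir)
>   JSON.pretty_generate({
>     mcpServers: {
>       weather: {
>         command: "bundle",
>         args: ["exec", "ruby", "weather.rb"],
>         cwd: project_dir
>       }
>     }
>   })
> end
>
> # Dir.pwd is the absolute path of the current directory.
> puts weather_config(Dir.pwd)
> ```
>
> If your configuration file already lists other servers, copy only the `weather` entry into the existing `mcpServers` object.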
>
> Save the file, and restart **Claude for Desktop**.

> [tab] Rust
>
> Let's get started with building our weather server! [You can find the complete code for what we'll be building here.](https://github.com/modelcontextprotocol/quickstart-resources/tree/main/weather-server-rust)
>
> ### Prerequisite knowledge
>
> This quickstart assumes you have familiarity with:
>
> * Rust programming language
> * Async/await in Rust
> * LLMs like Claude
>
> ### Logging in MCP Servers
>
> When implementing MCP servers, be careful about how you handle logging:
>
> **For STDIO-based servers:** Never use `println!()` or `print!()`, as they write to standard output (stdout). Writing to stdout will corrupt the JSON-RPC messages and break your server.
>
> **For HTTP-based servers:** Standard output logging is fine since it doesn't interfere with HTTP responses.
>
> ### Best Practices
>
> * Use a logging library that writes to stderr or files, such as `tracing` or `log` in Rust.
> * Configure your logging framework to avoid stdout output.
>
> ### Quick Examples
>
> ```rust theme={null}
> // ❌ Bad (STDIO)
> println!("Processing request");
>
> // ✅ Good (STDIO)
> eprintln!("Processing request"); // writes to stderr
> ```
>
> ### System requirements
>
> * Rust 1.88 or higher installed. This is the minimum version the `rmcp` crate declares.
> * Cargo (comes with Rust installation).
>
> ### Set up your environment
>
> First, let's install Rust if you haven't already. You can install Rust from [rust-lang.org](https://www.rust-lang.org/tools/install):
>
> ```bash macOS/Linux theme={null}
> curl --proto '=https' --tlsv1.2 -sSf https://sh.rustup.rs | sh
> ```
>
> ```powershell Windows theme={null}
> # Download and run rustup-init.exe from https://rustup.rs/
> ```
>
> Verify your Rust installation:
>
> ```bash theme={null}
> rustc --version
> cargo --version
> ```
>
> Now, let's create and set up our project:
>
> ```bash macOS/Linux theme={null}
> # Create a new Rust project
> cargo new weather
> cd weather
> ```
>
> ```powershell Windows theme={null}
> # Create a new Rust project
> cargo new weather
> cd weather
> ```
>
> Update your `Cargo.toml` to add the required dependencies:
>
> ```toml Cargo.toml theme={null}
> [package]
> name = "weather"
> version = "0.1.0"
> edition = "2024"
>
> [dependencies]
> rmcp = { version = "3.4", features = ["server", "macros", "transport-io"] }
> tokio = { version = "1.53", features = ["full"] }
> reqwest = { version = "0.13", features = ["json"] }
> serde = { version = "1.0", features = ["derive"] }
> serde_json = "1.0"
> anyhow = "1.0"
> ```
>
> Now let's dive into building your server.
>
> ## Building your server
>
> ### Importing packages and constants
>
> Open `src/main.rs` and add these imports and constants at the top:
>
> ```rust theme={null}
> use anyhow::Result;
> use rmcp::{
>     ErrorData, ServerHandler, ServiceExt,
>     handler::server::{router::tool::ToolRouter, tool::schema_for_output, wrapper::Parameters},
>     model::*,
>     schemars::{self, JsonSchema},
>     tool, tool_handler, tool_router,
>     transport::stdio,
> };
> use serde::Deserialize;
> use serde::de::DeserializeOwned;
> use serde::Serialize;
>
> const NWS_API_BASE: &str = "https://api.weather.gov";
> const USER_AGENT: &str = "weather-app/1.0";
> ```
>
> The `rmcp` crate provides the Model Context Protocol SDK for Rust, with features for server implementation, procedural macros, and stdio transport. `Parameters` unwraps the arguments a client sends to a tool, `schema_for_output` builds the JSON Schema a tool advertises for its results, and `stdio` is the standard input and output transport.
>
> ### Data structures
>
> Next, let's define the data structures for deserializing responses from the National Weather Service API:
>
> ```rust theme={null}
> #[derive(Debug, Deserialize)]
> struct AlertsResponse {
>     features: Vec<AlertFeature>,
> }
>
> #[derive(Debug, Deserialize)]
> struct AlertFeature {
>     properties: AlertProperties,
> }
>
> #[derive(Debug, Deserialize)]
> struct AlertProperties {
>     event: Option<String>,
>     #[serde(rename = "areaDesc")]
>     area_desc: Option<String>,
>     severity: Option<String>,
>     description: Option<String>,
>     instruction: Option<String>,
> }
>
> #[derive(Debug, Deserialize)]
> struct PointsResponse {
>     properties: PointsProperties,
> }
>
> #[derive(Debug, Deserialize)]
> struct PointsProperties {
>     forecast: String,
> }
>
> #[derive(Debug, Deserialize)]
> struct ForecastResponse {
>     properties: ForecastProperties,
> }
>
> #[derive(Debug, Deserialize)]
> struct ForecastProperties {
>     periods: Vec<ForecastPeriod>,
> }
>
> #[derive(Debug, Deserialize)]
> struct ForecastPeriod {
>     name: String,
>     temperature: i32,
>     #[serde(rename = "temperatureUnit")]
>     temperature_unit: String,
>     #[serde(rename = "windSpeed")]
>     wind_speed: String,
>     #[serde(rename = "windDirection")]
>     wind_direction: String,
>     #[serde(rename = "detailedForecast")]
>     detailed_forecast: String,
> }
> ```
>
> Each tool also returns structured content alongside its text, so let's define the types that describe it. Deriving `JsonSchema` lets the server advertise their shape as the tool's output schema, and the doc comments become property descriptions in that schema:
>
> ```rust theme={null}
> /// One element of `get_alerts`' structured content. Declaring `Vec<Alert>` as
> /// the output schema makes `structuredContent` a top-level JSON array rather
> /// than an object wrapping one, which revision 2026-07-28 is the first to allow.
> #[derive(Debug, Serialize, JsonSchema)]
> pub struct Alert {
>     /// The kind of weather event.
>     event: String,
>     /// The area the alert covers.
>     area: String,
>     /// How severe the event is.
>     severity: String,
>     /// What is happening.
>     description: String,
>     /// What people in the area should do.
>     instructions: String,
> }
>
> /// `get_forecast`' structured content: the object case.
> #[derive(Debug, Serialize, JsonSchema)]
> pub struct Forecast {
>     /// Latitude the forecast is for.
>     latitude: f32,
>     /// Longitude the forecast is for.
>     longitude: f32,
>     /// The forecast periods, soonest first.
>     periods: Vec<Period>,
> }
>
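> /// One forecast period within a `Forecast`.
> #[derive(Debug, Serialize, JsonSchema)]
> pub struct Period {
>     /// Name of the period.
>     name: String,
>     /// Forecast temperature, in `temperature_unit`.
>     temperature: i32,
>     /// Unit of `temperature`.
>     temperature_unit: String,
>     /// Wind speed, as text.
>     wind_speed: String,
>     /// Wind direction.
>     wind_direction: String,
>     /// Full text of the forecast.
>     detailed_forecast: String,
> }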
> ```
>
> ### Helper functions
>
> Add helper functions for making API requests, formatting text, and building a tool result that carries both text and structured content:
>
> ```rust theme={null}
> async fn make_nws_request<T: DeserializeOwned>(url: &str) -> Result<T> {
>     let client = reqwest::Client::new();
>     let rsp = client
>         .get(url)
>         .header(reqwest::header::USER_AGENT, USER_AGENT)
>         .header(reqwest::header::ACCEPT, "application/geo+json")
>         .send()
>         .await?
>         .error_for_status()?;
>     Ok(rsp.json::<T>().await?)
> }
>
> fn format_alert(alert: &Alert) -> String {
>     format!(
>         "Event: {}\nArea: {}\nSeverity: {}\nDescription: {}\nInstructions: {}",
>         alert.event, alert.area, alert.severity, alert.description, alert.instructions
>     )
> }
>
> fn format_period(period: &Period) -> String {
>     format!(
>         "{}:\nTemperature: {}°{}\nWind: {} {}\nForecast: {}",
>         period.name,
>         period.temperature,
>         period.temperature_unit,
>         period.wind_speed,
>         period.wind_direction,
>         period.detailed_forecast
>     )
> }
>
> /// Build a result carrying both channels.
> fn dual_channel_result(
>     text: String,
>     structured: impl Serialize,
> ) -> Result<CallToolResult, ErrorData> {
>     let value = serde_json::to_value(structured).map_err(|e| {
>         ErrorData::internal_error(format!("failed to serialize structured content: {e}"), None)
>     })?;
>     let mut result = CallToolResult::success(vec![ContentBlock::text(text)]);
>     result.structured_content = Some(value);
>     Ok(result)
> }
> ```
>
> `dual_channel_result` builds a `CallToolResult` whose `content` holds the human-readable text and whose `structured_content` holds the JSON that matches the tool's output schema.
>
> ### Implementing the Weather server and tools
>
> Now define the request types that MCP clients will send:
>
> ```rust theme={null}
> #[derive(serde::Deserialize, JsonSchema)]
> pub struct MCPForecastRequest {
>     /// Latitude of the location.
>     latitude: f32,
>     /// Longitude of the location.
>     longitude: f32,
> }
>
> #[derive(serde::Deserialize, JsonSchema)]
> pub struct MCPAlertRequest {
>     /// Two-letter US state code (e.g. CA, NY).
>     state: String,
> }
> ```
>
> Next, let's implement the `Weather` server struct and its tool handlers:
>
> ```rust theme={null}
> #[derive(Clone)]
> pub struct Weather {
>     tool_router: ToolRouter<Weather>,
> }
>
> #[tool_router(router = tool_router)]
> impl Weather {
>     fn new() -> Self {
>         Self {
>             tool_router: Self::tool_router(),
>         }
>     }
>
>     #[tool(
>         description = "Get weather alerts for a US state.",
>         output_schema = schema_for_output::<Vec<Alert>>()
>     )]
>     async fn get_alerts(
>         &self,
>         Parameters(MCPAlertRequest { state }): Parameters<MCPAlertRequest>,
>     ) -> Result<CallToolResult, ErrorData> {
>         let state = state.to_uppercase();
>         let url = format!("{NWS_API_BASE}/alerts/active/area/{state}");
>
>         let Ok(data) = make_nws_request::<AlertsResponse>(&url).await else {
>             return Ok(CallToolResult::error(vec![ContentBlock::text(format!(
>                 "Unable to fetch alerts for {state}."
>             ))]));
>         };
>
>         // An empty result is an empty array, not an error.
>         let alerts: Vec<Alert> = data
>             .features
>             .into_iter()
>             .map(|feature| {
>                 let props = feature.properties;
>                 Alert {
>                     event: props.event.unwrap_or_else(|| "Unknown".into()),
>                     area: props.area_desc.unwrap_or_else(|| "Unknown".into()),
>                     severity: props.severity.unwrap_or_else(|| "Unknown".into()),
>                     description: props
>                         .description
>                         .unwrap_or_else(|| "No description available".into()),
>                     instructions: props
>                         .instruction
>                         .unwrap_or_else(|| "No specific instructions provided".into()),
>                 }
>             })
>             .collect();
>
>         let text = if alerts.is_empty() {
>             "No active alerts for this state.".to_string()
>         } else {
>             alerts
>                 .iter()
>                 .map(format_alert)
>                 .collect::<Vec<_>>()
>                 .join("\n---\n")
>         };
>
>         dual_channel_result(text, &alerts)
>     }
>
>     #[tool(
>         description = "Get weather forecast for a location.",
>         output_schema = schema_for_output::<Forecast>()
>     )]
>     async fn get_forecast(
>         &self,
>         Parameters(MCPForecastRequest {
>             latitude,
>             longitude,
>         }): Parameters<MCPForecastRequest>,
>     ) -> Result<CallToolResult, ErrorData> {
>         let points_url = format!("{NWS_API_BASE}/points/{latitude},{longitude}");
>         let Ok(points_data) = make_nws_request::<PointsResponse>(&points_url).await else {
>             return Ok(CallToolResult::error(vec![ContentBlock::text(
>                 "Unable to fetch forecast data for this location.",
>             )]));
>         };
>
>         let forecast_url = points_data.properties.forecast;
>         let Ok(forecast_data) = make_nws_request::<ForecastResponse>(&forecast_url).await else {
>             return Ok(CallToolResult::error(vec![ContentBlock::text(
>                 "Unable to fetch detailed forecast.",
>             )]));
>         };
>
>         let forecast = Forecast {
>             latitude,
>             longitude,
>             periods: forecast_data
>                 .properties
>                 .periods
>                 .into_iter()
>                 .take(5) // Next 5 periods only
>                 .map(|p| Period {
>                     name: p.name,
>                     temperature: p.temperature,
>                     temperature_unit: p.temperature_unit,
>                     wind_speed: p.wind_speed,
>                     wind_direction: p.wind_direction,
>                     detailed_forecast: p.detailed_forecast,
>                 })
>                 .collect(),
>         };
>
>         let text = forecast
>             .periods
>             .iter()
>             .map(format_period)
>             .collect::<Vec<_>>()
>             .join("\n---\n");
>
>         dual_channel_result(text, &forecast)
>     }
> }
> ```
>
> The `#[tool_router]` macro automatically generates the routing logic, and the `#[tool]` attribute marks methods as MCP tools. Each tool declares an `output_schema` and returns `Result<CallToolResult, ErrorData>`. A failed request to the weather service is reported with `CallToolResult::error`, which the client receives as a tool failure.
>
> ### Implementing the ServerHandler
>
> Implement the `ServerHandler` trait to declare the server's name, version, and capabilities:
>
> ```rust theme={null}
> #[tool_handler(router = self.tool_router)]
> impl ServerHandler for Weather {
>     fn get_info(&self) -> ServerConfig {
>         let mut info = ServerConfig::default();
>         // Without this the server reports rmcp's own crate name and version
>         // rather than its own.
>         info.server_info = Implementation::new("weather", "1.0.0");
>         info.capabilities = ServerCapabilities::builder().enable_tools().build();
>         info
>     }
> }
> ```
>
> `get_info` returns a `ServerConfig`. Setting `server_info` makes the server report its own name and version instead of those of the `rmcp` crate.
>
> ### Running the server
>
> Finally, implement the `main` function to run the server over the stdio transport:
>
> ```rust theme={null}
> #[tokio::main]
> async fn main() -> Result<()> {
>     let service = Weather::new().serve(stdio()).await?;
>     service.waiting().await?;
>     Ok(())
> }
> ```
>
> Build your server with:
>
> ```bash theme={null}
> cargo build --release
> ```
>
> The compiled binary will be at `target/release/weather` (`target\release\weather.exe` on Windows).
>
> Let's now test your server from an existing MCP host, Claude for Desktop.
>
> ## Testing your server with Claude for Desktop
>
> First, make sure you have Claude for Desktop installed. [You can install the latest version here.](https://claude.ai/download) If you already have Claude for Desktop, **make sure it's updated to the latest version.**
>
> We'll need to configure Claude for Desktop for whichever MCP servers you want to use. To do this, open your Claude for Desktop configuration file in a text editor, and create the file if it doesn't exist. On macOS it is at `~/Library/Application Support/Claude/claude_desktop_config.json`; the commands below show the Linux and Windows locations.
>
> For example, if you have [VS Code](https://code.visualstudio.com/) installed:
>
> ```bash Linux theme={null}
> code ~/.config/Claude/claude_desktop_config.json
> ```
>
> ```bash macOS theme={null}
> code ~/Library/Application\ Support/Claude/claude_desktop_config.json
> ```
>
> ```powershell Windows theme={null}
> code $env:AppData\Claude\claude_desktop_config.json
> ```
>
> You'll then add your servers in the `mcpServers` key. The MCP UI elements will only show up in Claude for Desktop if at least one server is properly configured.
>
> In this case, we'll add our single weather server like so:
>
> ```json macOS/Linux theme={null}
> {
>   "mcpServers": {
>     "weather": {
>       "command": "/ABSOLUTE/PATH/TO/PARENT/FOLDER/weather/target/release/weather"
>     }
>   }
> }
> ```
>
> ```json Windows theme={null}
> {
>   "mcpServers": {
>     "weather": {
>       "command": "C:\\ABSOLUTE\\PATH\\TO\\PARENT\\FOLDER\\weather\\target\\release\\weather.exe"
>     }
>   }
> }
> ```
>
> > [!NOTE]
> >
> > Make sure you pass in the absolute path to your compiled binary. To build it, run `pwd` on macOS/Linux or `cd` in Windows Command Prompt from your project directory, then append `target/release/weather` to the result. On Windows, remember to use double backslashes (`\\`) or forward slashes (`/`) in the JSON path, and add the `.exe` extension.
>
> This tells Claude for Desktop:
>
> 1. There's an MCP server named "weather"
> 2. To launch it by running the compiled binary at the specified path
>
> Save the file, and restart **Claude for Desktop**.

> [tab] Go
>
> Let's get started with building our weather server! [You can find the complete code for what we'll be building here.](https://github.com/modelcontextprotocol/quickstart-resources/tree/main/weather-server-go)
>
> ### Prerequisite knowledge
>
> This quickstart assumes you have familiarity with:
>
> * Go
> * LLMs like Claude
>
> ### Logging in MCP Servers
>
> When implementing MCP servers, be careful about how you handle logging:
>
> **For STDIO-based servers:** Never use `fmt.Println()` or `fmt.Printf()`, as they write to standard output (stdout). Writing to stdout will corrupt the JSON-RPC messages and break your server.
>
> **For HTTP-based servers:** Standard output logging is fine since it doesn't interfere with HTTP responses.
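>
> To see why a stray print is harmful, consider that the stdio transport carries one JSON-RPC message per line, so a client expects every stdout line to be JSON. Here is a minimal standalone sketch (not part of `main.go`); the `invalidLines` helper and the captured output are hypothetical:
>
> ```go theme={null}
> package main
>
> import (
> 	"encoding/json"
> 	"fmt"
> 	"strings"
> )
>
> // invalidLines (hypothetical helper) returns every line of captured stdout
> // that is not valid JSON and so cannot be a JSON-RPC message.
> func invalidLines(stdout string) []string {
> 	var bad []string
> 	for _, line := range strings.Split(strings.TrimSpace(stdout), "\n") {
> 		if !json.Valid([]byte(line)) {
> 			bad = append(bad, line)
> 		}
> 	}
> 	return bad
> }
>
> func main() {
> 	// Assumed sample: a log line printed to stdout just before a real response.
> 	captured := "Processing request\n" + `{"jsonrpc":"2.0","id":1,"result":{}}` + "\n"
> 	fmt.Println(invalidLines(captured)) // prints [Processing request]
> }
> ```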
>
> ### Best Practices
>
> * Use `log.Println()` (which defaults to stderr) or a logging library that writes to stderr or files.
> * Use `fmt.Fprintf(os.Stderr, ...)` to write to stderr explicitly.
>
> ### Quick Examples
>
> ```go theme={null}
> // ❌ Bad (STDIO)
> fmt.Println("Processing request")
>
> // ✅ Good (STDIO)
> log.Println("Processing request") // defaults to stderr
>
> // ✅ Good (STDIO)
> fmt.Fprintln(os.Stderr, "Processing request")
> ```
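>
> If you prefer structured logs, one option is the standard library's `log/slog` package pointed at stderr. This is a standalone sketch; the `newLogger` helper and the log fields are hypothetical:
>
> ```go theme={null}
> package main
>
> import (
> 	"io"
> 	"log/slog"
> 	"os"
> )
>
> // newLogger (hypothetical helper) writes key=value log lines to w.
> func newLogger(w io.Writer) *slog.Logger {
> 	return slog.New(slog.NewTextHandler(w, nil))
> }
>
> func main() {
> 	// Passing os.Stderr keeps stdout free for JSON-RPC messages.
> 	logger := newLogger(os.Stderr)
> 	logger.Info("processing request", "tool", "get_alerts")
> }
> ```
>
> Taking an `io.Writer` lets you swap in a file later without touching the call sites.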
>
> ### System requirements
>
> * Go 1.25 or higher installed.
>
> ### Set up your environment
>
> First, let's install Go if you haven't already. You can download and install Go from [go.dev](https://go.dev/dl/).
>
> Verify your Go installation:
>
> ```bash theme={null}
> go version
> ```
>
> Now, let's create and set up our project:
>
> ```bash macOS/Linux theme={null}
> # Create a new directory for our project
> mkdir weather
> cd weather
>
> # Initialize Go module
> go mod init weather
>
> # Install dependencies
> go get github.com/modelcontextprotocol/go-sdk/mcp
>
> # Create our server file
> touch main.go
> ```
>
> ```powershell Windows theme={null}
> # Create a new directory for our project
> md weather
> cd weather
>
> # Initialize Go module
> go mod init weather
>
> # Install dependencies
> go get github.com/modelcontextprotocol/go-sdk/mcp
>
> # Create our server file
> new-item main.go
> ```
>
> Now let's dive into building your server.
>
> ## Building your server
>
> ### Importing packages and constants
>
> Add these to the top of your `main.go`:
>
> ```go theme={null}
> package main
>
> import (
> 	"cmp"
> 	"context"
> 	"encoding/json"
> 	"fmt"
> 	"io"
> 	"log"
> 	"net/http"
> 	"strings"
>
> 	"github.com/modelcontextprotocol/go-sdk/mcp"
> )
>
> const (
> 	NWSAPIBase = "https://api.weather.gov"
> 	UserAgent  = "weather-app/1.0"
> )
> ```
>
> ### Data structures
>
> Next, let's define the data structures used by our tools:
>
> ```go theme={null}
> type PointsResponse struct {
> 	Properties struct {
> 		Forecast string `json:"forecast"`
> 	} `json:"properties"`
> }
>
> type ForecastResponse struct {
> 	Properties struct {
> 		Periods []ForecastPeriod `json:"periods"`
> 	} `json:"properties"`
> }
>
> type ForecastPeriod struct {
> 	Name             string `json:"name"`
> 	Temperature      int    `json:"temperature"`
> 	TemperatureUnit  string `json:"temperatureUnit"`
> 	WindSpeed        string `json:"windSpeed"`
> 	WindDirection    string `json:"windDirection"`
> 	DetailedForecast string `json:"detailedForecast"`
> }
>
> type AlertsResponse struct {
> 	Features []AlertFeature `json:"features"`
> }
>
> type AlertFeature struct {
> 	Properties AlertProperties `json:"properties"`
> }
>
> type AlertProperties struct {
> 	Event       string `json:"event"`
> 	AreaDesc    string `json:"areaDesc"`
> 	Severity    string `json:"severity"`
> 	Description string `json:"description"`
> 	Instruction string `json:"instruction"`
> }
>
> type ForecastInput struct {
> 	Latitude  float64 `json:"latitude" jsonschema:"Latitude of the location"`
> 	Longitude float64 `json:"longitude" jsonschema:"Longitude of the location"`
> }
>
> type AlertsInput struct {
> 	State string `json:"state" jsonschema:"Two-letter US state code (e.g. CA, NY)"`
> }
> ```
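>
> These structs only name the fields the tools read. The standalone sketch below uses a trimmed-down `AlertsResponse` and a made-up payload (an assumption, not real API output) to show two `encoding/json` behaviors the server relies on: unknown keys are ignored, and a JSON `null` leaves a `string` field empty. The `decodeAlerts` helper is hypothetical:
>
> ```go theme={null}
> package main
>
> import (
> 	"encoding/json"
> 	"fmt"
> )
>
> // Trimmed copy of the tutorial's types, keeping two alert fields.
> type AlertsResponse struct {
> 	Features []struct {
> 		Properties struct {
> 			Event       string `json:"event"`
> 			Instruction string `json:"instruction"`
> 		} `json:"properties"`
> 	} `json:"features"`
> }
>
> // decodeAlerts (hypothetical helper) parses a JSON payload into AlertsResponse.
> func decodeAlerts(payload string) (AlertsResponse, error) {
> 	var resp AlertsResponse
> 	err := json.Unmarshal([]byte(payload), &resp)
> 	return resp, err
> }
>
> func main() {
> 	// Assumed sample: "extra" has no matching field and "instruction" is null.
> 	payload := `{"features":[{"properties":{"event":"Flood Watch","instruction":null,"extra":1}}]}`
> 	resp, err := decodeAlerts(payload)
> 	if err != nil {
> 		panic(err)
> 	}
> 	props := resp.Features[0].Properties
> 	fmt.Printf("%q %q\n", props.Event, props.Instruction) // prints "Flood Watch" ""
> }
> ```
>
> Those empty strings are why `formatAlert` falls back to default text with `cmp.Or`.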
>
> ### Helper functions
>
> Next, let's add our helper functions for querying and formatting the data from the National Weather Service API:
>
> ```go theme={null}
> func makeNWSRequest[T any](ctx context.Context, url string) (*T, error) {
> 	req, err := http.NewRequestWithContext(ctx, http.MethodGet, url, nil)
> 	if err != nil {
> 		return nil, fmt.Errorf("failed to create request: %w", err)
> 	}
>
> 	req.Header.Set("User-Agent", UserAgent)
> 	req.Header.Set("Accept", "application/geo+json")
>
> 	client := http.DefaultClient
> 	resp, err := client.Do(req)
> 	if err != nil {
> 		return nil, fmt.Errorf("failed to make request to %s: %w", url, err)
> 	}
> 	defer resp.Body.Close()
>
> 	if resp.StatusCode != http.StatusOK {
> 		body, _ := io.ReadAll(resp.Body)
> 		return nil, fmt.Errorf("HTTP error %d: %s", resp.StatusCode, string(body))
> 	}
>
> 	var result T
> 	if err := json.NewDecoder(resp.Body).Decode(&result); err != nil {
> 		return nil, fmt.Errorf("failed to decode response: %w", err)
> 	}
>
> 	return &result, nil
> }
>
> func formatAlert(alert AlertFeature) string {
> 	props := alert.Properties
> 	event := cmp.Or(props.Event, "Unknown")
> 	areaDesc := cmp.Or(props.AreaDesc, "Unknown")
> 	severity := cmp.Or(props.Severity, "Unknown")
> 	description := cmp.Or(props.Description, "No description available")
> 	instruction := cmp.Or(props.Instruction, "No specific instructions provided")
>
> 	return fmt.Sprintf(`
> Event: %s
> Area: %s
> Severity: %s
> Description: %s
> Instructions: %s
> `, event, areaDesc, severity, description, instruction)
> }
>
> func formatPeriod(period ForecastPeriod) string {
> 	return fmt.Sprintf(`
> %s:
> Temperature: %d°%s
> Wind: %s %s
> Forecast: %s
> `, period.Name, period.Temperature, period.TemperatureUnit,
> 		period.WindSpeed, period.WindDirection, period.DetailedForecast)
> }
> ```
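>
> `makeNWSRequest` uses `http.DefaultClient`, which sets no timeout and always calls the real API. One possible variation accepts the client as a parameter, so you can set a timeout and exercise the logic offline. In this standalone sketch, `fetchJSON`, `stubClient`, the 30-second timeout, and the `example.com` URLs are all assumptions:
>
> ```go theme={null}
> package main
>
> import (
> 	"context"
> 	"encoding/json"
> 	"fmt"
> 	"io"
> 	"net/http"
> 	"strings"
> 	"time"
> )
>
> type PointsResponse struct {
> 	Properties struct {
> 		Forecast string `json:"forecast"`
> 	} `json:"properties"`
> }
>
> // roundTripFunc adapts a plain function to http.RoundTripper.
> type roundTripFunc func(*http.Request) (*http.Response, error)
>
> func (f roundTripFunc) RoundTrip(r *http.Request) (*http.Response, error) { return f(r) }
>
> // stubClient (hypothetical) answers every request with a canned response.
> func stubClient(status int, body string) *http.Client {
> 	return &http.Client{
> 		Timeout: 30 * time.Second, // assumed value
> 		Transport: roundTripFunc(func(r *http.Request) (*http.Response, error) {
> 			return &http.Response{
> 				StatusCode: status,
> 				Header:     make(http.Header),
> 				Body:       io.NopCloser(strings.NewReader(body)),
> 				Request:    r,
> 			}, nil
> 		}),
> 	}
> }
>
> // fetchJSON (hypothetical) is a simplified makeNWSRequest with an injected client.
> func fetchJSON[T any](ctx context.Context, client *http.Client, url string) (*T, error) {
> 	req, err := http.NewRequestWithContext(ctx, http.MethodGet, url, nil)
> 	if err != nil {
> 		return nil, err
> 	}
> 	resp, err := client.Do(req)
> 	if err != nil {
> 		return nil, err
> 	}
> 	defer resp.Body.Close()
> 	if resp.StatusCode != http.StatusOK {
> 		return nil, fmt.Errorf("HTTP error %d", resp.StatusCode)
> 	}
> 	var result T
> 	if err := json.NewDecoder(resp.Body).Decode(&result); err != nil {
> 		return nil, err
> 	}
> 	return &result, nil
> }
>
> func main() {
> 	ctx := context.Background()
> 	ok := stubClient(200, `{"properties":{"forecast":"https://example.com/forecast"}}`)
> 	points, err := fetchJSON[PointsResponse](ctx, ok, "https://example.com/points")
> 	if err != nil {
> 		panic(err)
> 	}
> 	fmt.Println(points.Properties.Forecast) // prints https://example.com/forecast
>
> 	_, err = fetchJSON[PointsResponse](ctx, stubClient(404, ""), "https://example.com/points")
> 	fmt.Println(err) // prints HTTP error 404
> }
> ```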
>
> ### Implementing tool execution
>
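> Each tool handler runs the logic of one tool. When a request to the weather service fails, the handler returns a result with `IsError: true` so the client sees a tool failure with a readable message. Let's add both handlers: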
>
> ```go theme={null}
> func getForecast(ctx context.Context, req *mcp.CallToolRequest, input ForecastInput) (
> 	*mcp.CallToolResult, any, error,
> ) {
> 	// Get points data
> 	pointsURL := fmt.Sprintf("%s/points/%f,%f", NWSAPIBase, input.Latitude, input.Longitude)
> 	pointsData, err := makeNWSRequest[PointsResponse](ctx, pointsURL)
> 	if err != nil {
> 		return &mcp.CallToolResult{
> 			Content: []mcp.Content{
> 				&mcp.TextContent{Text: "Unable to fetch forecast data for this location."},
> 			},
> 			IsError: true,
> 		}, nil, nil
> 	}
>
> 	// Get forecast data
> 	forecastURL := pointsData.Properties.Forecast
> 	if forecastURL == "" {
> 		return &mcp.CallToolResult{
> 			Content: []mcp.Content{
> 				&mcp.TextContent{Text: "Unable to fetch forecast URL."},
> 			},
> 			IsError: true,
> 		}, nil, nil
> 	}
>
> 	forecastData, err := makeNWSRequest[ForecastResponse](ctx, forecastURL)
> 	if err != nil {
> 		return &mcp.CallToolResult{
> 			Content: []mcp.Content{
> 				&mcp.TextContent{Text: "Unable to fetch detailed forecast."},
> 			},
> 			IsError: true,
> 		}, nil, nil
> 	}
>
> 	// Format the periods
> 	periods := forecastData.Properties.Periods
> 	if len(periods) == 0 {
> 		return &mcp.CallToolResult{
> 			Content: []mcp.Content{
> 				&mcp.TextContent{Text: "No forecast periods available."},
> 			},
> 			IsError: true,
> 		}, nil, nil
> 	}
>
> 	// Show next 5 periods
> 	var forecasts []string
> 	for i := range min(5, len(periods)) {
> 		forecasts = append(forecasts, formatPeriod(periods[i]))
> 	}
>
> 	result := strings.Join(forecasts, "\n---\n")
>
> 	return &mcp.CallToolResult{
> 		Content: []mcp.Content{
> 			&mcp.TextContent{Text: result},
> 		},
> 	}, nil, nil
> }
>
> func getAlerts(ctx context.Context, req *mcp.CallToolRequest, input AlertsInput) (
> 	*mcp.CallToolResult, any, error,
> ) {
> 	// Build alerts URL
> 	stateCode := strings.ToUpper(input.State)
> 	alertsURL := fmt.Sprintf("%s/alerts/active/area/%s", NWSAPIBase, stateCode)
>
> 	alertsData, err := makeNWSRequest[AlertsResponse](ctx, alertsURL)
> 	if err != nil {
> 		return &mcp.CallToolResult{
> 			Content: []mcp.Content{
> 				&mcp.TextContent{Text: "Unable to fetch alerts."},
> 			},
> 			IsError: true,
> 		}, nil, nil
> 	}
>
> 	// Check if there are any alerts
> 	if len(alertsData.Features) == 0 {
> 		return &mcp.CallToolResult{
> 			Content: []mcp.Content{
> 				&mcp.TextContent{Text: "No active alerts for this state."},
> 			},
> 		}, nil, nil
> 	}
>
> 	// Format alerts
> 	var alerts []string
> 	for _, feature := range alertsData.Features {
> 		alerts = append(alerts, formatAlert(feature))
> 	}
>
> 	result := strings.Join(alerts, "\n---\n")
>
> 	return &mcp.CallToolResult{
> 		Content: []mcp.Content{
> 			&mcp.TextContent{Text: result},
> 		},
> 	}, nil, nil
> }
> ```
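>
> The SDK serializes these results for you, but it can help to see roughly what the client receives. This standalone sketch uses simplified, hypothetical types (`textContent`, `toolResult`, `textResult`) rather than the SDK's own, and omits any other fields a real result may carry:
>
> ```go theme={null}
> package main
>
> import (
> 	"encoding/json"
> 	"fmt"
> )
>
> // Simplified stand-ins (assumed) for mcp.TextContent and mcp.CallToolResult.
> type textContent struct {
> 	Type string `json:"type"`
> 	Text string `json:"text"`
> }
>
> type toolResult struct {
> 	Content []textContent `json:"content"`
> 	IsError bool          `json:"isError,omitempty"` // omitted when false
> }
>
> // textResult (hypothetical) renders a single-text result as JSON.
> func textResult(text string, isError bool) string {
> 	data, err := json.Marshal(toolResult{
> 		Content: []textContent{{Type: "text", Text: text}},
> 		IsError: isError,
> 	})
> 	if err != nil {
> 		panic(err)
> 	}
> 	return string(data)
> }
>
> func main() {
> 	// {"content":[{"type":"text","text":"Unable to fetch alerts."}],"isError":true}
> 	fmt.Println(textResult("Unable to fetch alerts.", true))
> 	// {"content":[{"type":"text","text":"No active alerts for this state."}]}
> 	fmt.Println(textResult("No active alerts for this state.", false))
> }
> ```
>
> As in `getAlerts`, an empty alert list is a normal result, while a failed fetch is flagged as an error.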
>
> ### Running the server
>
> Finally, implement the main function to run the server:
>
> ```go theme={null}
> func main() {
> 	// Create MCP server
> 	server := mcp.NewServer(&mcp.Implementation{
> 		Name:    "weather",
> 		Version: "1.0.0",
> 	}, nil)
>
> 	// Add get_forecast tool
> 	mcp.AddTool(server, &mcp.Tool{
> 		Name:        "get_forecast",
> 		Description: "Get weather forecast for a location",
> 	}, getForecast)
>
> 	// Add get_alerts tool
> 	mcp.AddTool(server, &mcp.Tool{
> 		Name:        "get_alerts",
> 		Description: "Get weather alerts for a US state",
> 	}, getAlerts)
>
> 	// Run server on stdio transport
> 	if err := server.Run(context.Background(), &mcp.StdioTransport{}); err != nil {
> 		log.Fatal(err)
> 	}
> }
> ```
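>
> `mcp.AddTool` decodes the arguments of each `tools/call` request into the handler's input type. As a rough standalone illustration of that step (not the SDK's code), the hypothetical `callParams` type and `pointsURL` helper below decode assumed sample arguments into `ForecastInput` and build the same URL that `getForecast` requests first:
>
> ```go theme={null}
> package main
>
> import (
> 	"encoding/json"
> 	"fmt"
> )
>
> const NWSAPIBase = "https://api.weather.gov"
>
> type ForecastInput struct {
> 	Latitude  float64 `json:"latitude"`
> 	Longitude float64 `json:"longitude"`
> }
>
> // callParams (hypothetical) holds the tool name and its still-encoded arguments.
> type callParams struct {
> 	Name      string          `json:"name"`
> 	Arguments json.RawMessage `json:"arguments"`
> }
>
> // pointsURL (hypothetical) checks the tool name, decodes the arguments,
> // and formats the points URL.
> func pointsURL(params string) (string, error) {
> 	var call callParams
> 	if err := json.Unmarshal([]byte(params), &call); err != nil {
> 		return "", err
> 	}
> 	if call.Name != "get_forecast" {
> 		return "", fmt.Errorf("unexpected tool %q", call.Name)
> 	}
> 	var input ForecastInput
> 	if err := json.Unmarshal(call.Arguments, &input); err != nil {
> 		return "", err
> 	}
> 	return fmt.Sprintf("%s/points/%f,%f", NWSAPIBase, input.Latitude, input.Longitude), nil
> }
>
> func main() {
> 	url, err := pointsURL(`{"name":"get_forecast","arguments":{"latitude":47.6062,"longitude":-122.3321}}`)
> 	if err != nil {
> 		panic(err)
> 	}
> 	fmt.Println(url) // prints https://api.weather.gov/points/47.606200,-122.332100
> }
> ```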
>
> Build your server with:
>
> ```bash theme={null}
> go build -o weather .
> ```
>
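> The compiled binary will be at `./weather`. On Windows, run `go build -o weather.exe .` instead, because `-o` uses the output name exactly as given.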
>
> Let's now test your server from an existing MCP host, Claude for Desktop.
>
> ## Testing your server with Claude for Desktop
>
> First, make sure you have Claude for Desktop installed. [You can install the latest version here.](https://claude.ai/download) If you already have Claude for Desktop, **make sure it's updated to the latest version.**
>
> We'll need to configure Claude for Desktop for whichever MCP servers you want to use. To do this, open your Claude for Desktop configuration file in a text editor, and create the file if it doesn't exist. On macOS it is at `~/Library/Application Support/Claude/claude_desktop_config.json`; the commands below show the Linux and Windows locations.
>
> For example, if you have [VS Code](https://code.visualstudio.com/) installed:
>
> ```bash Linux theme={null}
> code ~/.config/Claude/claude_desktop_config.json
> ```
>
> ```bash macOS theme={null}
> code ~/Library/Application\ Support/Claude/claude_desktop_config.json
> ```
>
> ```powershell Windows theme={null}
> code $env:AppData\Claude\claude_desktop_config.json
> ```
>
> You'll then add your servers in the `mcpServers` key. The MCP UI elements will only show up in Claude for Desktop if at least one server is properly configured.
>
> In this case, we'll add our single weather server like so:
>
> ```json macOS/Linux theme={null}
> {
>   "mcpServers": {
>     "weather": {
>       "command": "/ABSOLUTE/PATH/TO/PARENT/FOLDER/weather/weather"
>     }
>   }
> }
> ```
>
> ```json Windows theme={null}
> {
>   "mcpServers": {
>     "weather": {
>       "command": "C:\\ABSOLUTE\\PATH\\TO\\PARENT\\FOLDER\\weather\\weather.exe"
>     }
>   }
> }
> ```
>
> > [!NOTE]
> >
> > Make sure you pass in the absolute path to your compiled binary. To build it, run `pwd` on macOS/Linux or `cd` in Windows Command Prompt from your project directory, then append the binary name (`weather`) to the result. On Windows, remember to use double backslashes (`\\`) or forward slashes (`/`) in the JSON path, and add the `.exe` extension.
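>
> If you'd rather not escape the path by hand, a small throwaway program can print the entry for you, since `encoding/json` doubles backslashes automatically. This is a sketch with a hypothetical `configJSON` helper; it assumes the working directory is the one that holds the `weather` binary:
>
> ```go theme={null}
> package main
>
> import (
> 	"encoding/json"
> 	"fmt"
> 	"path/filepath"
> 	"runtime"
> )
>
> // configJSON (hypothetical) renders an mcpServers entry for the given binary path.
> func configJSON(binaryPath string) (string, error) {
> 	config := map[string]any{
> 		"mcpServers": map[string]any{
> 			"weather": map[string]string{"command": binaryPath},
> 		},
> 	}
> 	data, err := json.MarshalIndent(config, "", "  ")
> 	return string(data), err
> }
>
> func main() {
> 	name := "weather"
> 	if runtime.GOOS == "windows" {
> 		name += ".exe"
> 	}
> 	// Assumption: the binary lives in the current working directory.
> 	path, err := filepath.Abs(name)
> 	if err != nil {
> 		panic(err)
> 	}
> 	out, err := configJSON(path)
> 	if err != nil {
> 		panic(err)
> 	}
> 	fmt.Println(out)
> }
> ```
>
> If your configuration already lists other servers, copy only the `weather` entry into the existing `mcpServers` object.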
>
> This tells Claude for Desktop:
>
> 1. There's an MCP server named "weather"
> 2. To launch it by running the compiled binary at the specified path
>
> Save the file, and restart **Claude for Desktop**.

> [tab] Java
>
> > [!NOTE]
> >
> > This server uses MCP protocol version 2025-11-25, as supported by the latest stable release of the Java SDK. Clients that also support that version can connect to it, but clients that support only 2026-07-28 cannot. See [backward compatibility](/specification/2026-07-28/basic/versioning#backward-compatibility-with-initialization-based-versions).
>
> > [!NOTE]
> >
> > This is a quickstart demo based on Spring AI MCP auto-configuration and boot starters.
> > To learn how to create sync and async MCP servers manually, consult the [Java SDK Server](https://java.sdk.modelcontextprotocol.io/) documentation.
>
> Let's get started with building our weather server!
> [You can find the complete code for what we'll be building here.](https://github.com/spring-projects/spring-ai-examples/tree/main/model-context-protocol/weather/starter-stdio-server)
>
> For more information, see the [MCP Server Boot Starter](https://docs.spring.io/spring-ai/reference/api/mcp/mcp-server-boot-starter-docs.html) reference documentation.
> For manual MCP Server implementation, refer to the [MCP Server Java SDK documentation](https://java.sdk.modelcontextprotocol.io/).
>
> ### Logging in MCP Servers
>
> When implementing MCP servers, be careful about how you handle logging:
>
> **For STDIO-based servers:** Never use `System.out.println()` or `System.out.print()`, as they write to standard output (stdout). Writing to stdout will corrupt the JSON-RPC messages and break your server.
>
> **For HTTP-based servers:** Standard output logging is fine since it doesn't interfere with HTTP responses.
>
> ### Best Practices
>
> * Use a logging library that writes to stderr or files.
> * Ensure any configured logging library will not write to stdout.
>
> ### System requirements
>
> * Java 17 or higher installed.
> * [Spring Boot 4.1.x](https://docs.spring.io/spring-boot/installing.html) or higher.
>
> ### Set up your environment
>
> Use the [Spring Initializer](https://start.spring.io/) to bootstrap the project.
>
> You will need to add the following dependencies:
>
> ```xml Maven theme={null}
> <dependencies>
>     <dependency>
>         <groupId>org.springframework.ai</groupId>
>         <artifactId>spring-ai-starter-mcp-server</artifactId>
>     </dependency>
>
>     <dependency>
>         <groupId>org.springframework</groupId>
>         <artifactId>spring-web</artifactId>
>     </dependency>
> </dependencies>
> ```
>
> ```groovy Gradle theme={null}
> dependencies {
>   implementation "org.springframework.ai:spring-ai-starter-mcp-server"
>   implementation "org.springframework:spring-web"
> }
> ```
>
> Then configure your application by setting the application properties:
>
> ```bash application.properties theme={null}
> spring.main.bannerMode=off
> logging.pattern.console=
> ```
>
> ```yaml application.yml theme={null}
> logging:
>   pattern:
>     console:
> spring:
>   main:
>     banner-mode: off
> ```
>
> The [Server Configuration Properties](https://docs.spring.io/spring-ai/reference/api/mcp/mcp-server-boot-starter-docs.html#_configuration_properties) documents all available properties.
>
> Now let's dive into building your server.
>
> ## Building your server
>
> ### Weather Service
>
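> Let's implement a [WeatherService.java](https://github.com/spring-projects/spring-ai-examples/blob/main/model-context-protocol/weather/starter-stdio-server/src/main/java/org/springframework/ai/mcp/sample/server/WeatherService.java) that uses a REST client to query the National Weather Service API. The response records and method bodies below are a minimal sketch and may differ from the linked file:
>
> ```java theme={null}
> import java.util.List;
> import java.util.Objects;
> import java.util.stream.Collectors;
>
> import com.fasterxml.jackson.annotation.JsonIgnoreProperties;
> import org.springframework.ai.tool.annotation.Tool;
> import org.springframework.ai.tool.annotation.ToolParam;
> import org.springframework.stereotype.Service;
> import org.springframework.web.client.RestClient;
>
> @Service
> public class WeatherService {
>
> 	// Illustrative records (names assumed) mapping only the NWS fields we read.
> 	@JsonIgnoreProperties(ignoreUnknown = true) public record Points(PointsProps properties) {}
> 	@JsonIgnoreProperties(ignoreUnknown = true) public record PointsProps(String forecast) {}
> 	@JsonIgnoreProperties(ignoreUnknown = true) public record Forecast(ForecastProps properties) {}
> 	@JsonIgnoreProperties(ignoreUnknown = true) public record ForecastProps(List<Period> periods) {}
> 	@JsonIgnoreProperties(ignoreUnknown = true) public record Period(String name, Integer temperature,
> 			String temperatureUnit, String windSpeed, String windDirection, String detailedForecast) {}
> 	@JsonIgnoreProperties(ignoreUnknown = true) public record Alerts(List<Feature> features) {}
> 	@JsonIgnoreProperties(ignoreUnknown = true) public record Feature(AlertProps properties) {}
> 	@JsonIgnoreProperties(ignoreUnknown = true) public record AlertProps(String event, String areaDesc,
> 			String severity, String description, String instruction) {}
>
> 	private final RestClient restClient;
>
> 	public WeatherService() {
> 		this.restClient = RestClient.builder()
> 			.baseUrl("https://api.weather.gov")
> 			.defaultHeader("Accept", "application/geo+json")
> 			.defaultHeader("User-Agent", "WeatherApiClient/1.0 (your@email.com)")
> 			.build();
> 	}
>
> 	@Tool(description = "Get weather forecast for a specific latitude/longitude")
> 	public String getWeatherForecastByLocation(
> 			double latitude,   // Latitude coordinate
> 			double longitude   // Longitude coordinate
> 	) {
> 		// Resolve the coordinates to a forecast URL, then fetch the forecast.
> 		Points points = restClient.get().uri("/points/{lat},{lon}", latitude, longitude)
> 			.retrieve().body(Points.class);
> 		Forecast forecast = restClient.get().uri(points.properties().forecast())
> 			.retrieve().body(Forecast.class);
> 		// Temperature and unit, wind speed and direction, detailed description.
> 		return forecast.properties().periods().stream()
> 			.map(p -> "%s:\nTemperature: %s°%s\nWind: %s %s\nForecast: %s".formatted(p.name(),
> 				p.temperature(), p.temperatureUnit(), p.windSpeed(), p.windDirection(), p.detailedForecast()))
> 			.collect(Collectors.joining("\n---\n"));
> 	}
>
> 	@Tool(description = "Get weather alerts for a US state")
> 	public String getAlerts(
> 			@ToolParam(description = "Two-letter US state code (e.g. CA, NY)") String state
> 	) {
> 		Alerts alerts = restClient.get().uri("/alerts/active/area/{state}", state)
> 			.retrieve().body(Alerts.class);
> 		if (alerts.features().isEmpty()) {
> 			return "No active alerts for this state.";
> 		}
> 		// Event type, affected area, severity, description, safety instructions.
> 		return alerts.features().stream().map(Feature::properties)
> 			.map(a -> "Event: %s\nArea: %s\nSeverity: %s\nDescription: %s\nInstructions: %s".formatted(
> 				a.event(), a.areaDesc(), a.severity(), a.description(),
> 				Objects.requireNonNullElse(a.instruction(), "No specific instructions provided")))
> 			.collect(Collectors.joining("\n---\n"));
> 	}
>
> 	// ......
> }
> ```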
>
> The `@Service` annotation registers the service in your application context.
> The Spring AI `@Tool` annotation marks a method as a tool and supplies its description.
>
> Once these methods are exposed through a `ToolCallbackProvider` bean, which we define next, the auto-configuration registers them with the MCP server.
>
> ### Create your Boot Application
>
> ```java theme={null}
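> import org.springframework.ai.tool.ToolCallbackProvider;
> import org.springframework.ai.tool.method.MethodToolCallbackProvider;
> import org.springframework.boot.SpringApplication;
> import org.springframework.boot.autoconfigure.SpringBootApplication;
> import org.springframework.context.annotation.Bean;
>
> @SpringBootApplication
> public class McpServerApplication {
>
> 	public static void main(String[] args) {
> 		SpringApplication.run(McpServerApplication.class, args);
> 	}
>
> 	// Expose the @Tool methods of WeatherService to the MCP server.
> 	@Bean
> 	public ToolCallbackProvider weatherTools(WeatherService weatherService) {
> 		return MethodToolCallbackProvider.builder().toolObjects(weatherService).build();
> 	}
> }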
> ```
>
> The `weatherTools` bean uses `MethodToolCallbackProvider` to convert the `@Tool` methods into callbacks that the MCP server can invoke.
>
> ### Running the server
>
> Finally, let's build the server:
>
> ```bash theme={null}
> ./mvnw clean install
> ```
>
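> This will generate an `mcp-weather-stdio-server-0.0.1-SNAPSHOT.jar` file in the `target` folder. The file name comes from your project's artifact ID and version, so adjust the paths below if yours differ.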
>
> Let's now test your server from an existing MCP host, Claude for Desktop.
>
> ## Testing your server with Claude for Desktop
>
> First, make sure you have Claude for Desktop installed.
> [You can install the latest version here.](https://claude.ai/download) If you already have Claude for Desktop, **make sure it's updated to the latest version.**
>
> We'll need to configure Claude for Desktop for whichever MCP servers you want to use.
> To do this, open your Claude for Desktop configuration file in a text editor, and create the file if it doesn't exist.
> On macOS it is at `~/Library/Application Support/Claude/claude_desktop_config.json`; the commands below show the Linux and Windows locations.
>
> For example, if you have [VS Code](https://code.visualstudio.com/) installed:
>
> ```bash Linux theme={null}
> code ~/.config/Claude/claude_desktop_config.json
> ```
>
> ```bash macOS theme={null}
> code ~/Library/Application\ Support/Claude/claude_desktop_config.json
> ```
>
> ```powershell Windows theme={null}
> code $env:AppData\Claude\claude_desktop_config.json
> ```
>
> You'll then add your servers in the `mcpServers` key.
> The MCP UI elements will only show up in Claude for Desktop if at least one server is properly configured.
>
> In this case, we'll add our single weather server like so:
>
> ```json macOS/Linux theme={null}
> {
>   "mcpServers": {
>     "spring-ai-mcp-weather": {
>       "command": "java",
>       "args": [
>         "-Dspring.ai.mcp.server.stdio=true",
>         "-jar",
>         "/ABSOLUTE/PATH/TO/PARENT/FOLDER/mcp-weather-stdio-server-0.0.1-SNAPSHOT.jar"
>       ]
>     }
>   }
> }
> ```
>
> ```json Windows theme={null}
> {
>   "mcpServers": {
>     "spring-ai-mcp-weather": {
>       "command": "java",
>       "args": [
>         "-Dspring.ai.mcp.server.stdio=true",
>         "-jar",
>         "C:\\ABSOLUTE\\PATH\\TO\\PARENT\\FOLDER\\mcp-weather-stdio-server-0.0.1-SNAPSHOT.jar"
>       ]
>     }
>   }
> }
> ```
>
> > [!NOTE]
> >
> > Make sure you pass in the absolute path to your server's JAR file, which the build places in the `target` folder.
>
> This tells Claude for Desktop:
>
> 1. There's an MCP server named "spring-ai-mcp-weather"
> 2. To launch it by running `java -Dspring.ai.mcp.server.stdio=true -jar /ABSOLUTE/PATH/TO/PARENT/FOLDER/mcp-weather-stdio-server-0.0.1-SNAPSHOT.jar`
>
> Save the file, and restart **Claude for Desktop**.
>
> ## Testing your server with a Java client
>
> ### Create an MCP Client manually
>
> Use the `McpClient` to connect to the server:
>
> ```java theme={null}
> var stdioParams = ServerParameters.builder("java")
>   .args("-Dspring.ai.mcp.server.stdio=true", "-jar", "/ABSOLUTE/PATH/TO/PARENT/FOLDER/mcp-weather-stdio-server-0.0.1-SNAPSHOT.jar")
>   .build();
>
> var stdioTransport = new StdioClientTransport(stdioParams, McpJsonDefaults.getMapper());
>
> var mcpClient = McpClient.sync(stdioTransport).build();
>
> mcpClient.initialize();
>
> ListToolsResult toolsList = mcpClient.listTools();
>
> CallToolResult weather = mcpClient.callTool(
>   new CallToolRequest("getWeatherForecastByLocation",
>       Map.of("latitude", 47.6062, "longitude", -122.3321)));
>
> CallToolResult alert = mcpClient.callTool(
>   new CallToolRequest("getAlerts", Map.of("state", "NY")));
>
> mcpClient.closeGracefully();
> ```
>
> ### Use the MCP Client Boot Starter
>
> Create a new boot starter application using the `spring-ai-starter-mcp-client` dependency:
>
> ```xml theme={null}
> <dependency>
>     <groupId>org.springframework.ai</groupId>
>     <artifactId>spring-ai-starter-mcp-client</artifactId>
> </dependency>
> ```
>
> Then set the `spring.ai.mcp.client.stdio.servers-configuration` property to point to your `claude_desktop_config.json`.
> You can reuse the existing Claude for Desktop configuration:
>
> ```properties theme={null}
> spring.ai.mcp.client.stdio.servers-configuration=file:PATH/TO/claude_desktop_config.json
> ```
>
> When you start your client application, the auto-configuration creates MCP clients for the servers listed in `claude_desktop_config.json`.
>
> For more information, see the [MCP Client Boot Starters](https://docs.spring.io/spring-ai/reference/api/mcp/mcp-client-boot-starter-docs.html) reference documentation.
>
> ## More Java MCP Server examples
>
> The [starter-webflux-server](https://github.com/spring-projects/spring-ai-examples/tree/main/model-context-protocol/weather/starter-webflux-server) example demonstrates how to create an HTTP-based MCP server with the WebFlux starter.
> It shows how to define and register MCP Tools, Resources, and Prompts using Spring Boot's auto-configuration capabilities.
> Set the `spring.ai.mcp.server.protocol=STREAMABLE` property to serve it over Streamable HTTP.
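>
> If you switch protocols often, a small helper can keep the property from being defined twice. This is a minimal sketch: `set_property` is a hypothetical name, and it assumes a plain `KEY=VALUE` properties file with no spaces around `=`.
>
> ```bash theme={null}
> # Hypothetical helper: write KEY=VALUE to FILE, replacing any existing KEY= line.
> set_property() {
>   local file="$1" key="$2" value="$3"
>   mkdir -p "$(dirname "$file")"
>   touch "$file"
>   # Keep every line that does not start with "KEY="
>   awk -v prefix="$key=" 'index($0, prefix) != 1' "$file" > "$file.tmp"
>   printf '%s=%s\n' "$key" "$value" >> "$file.tmp"
>   mv "$file.tmp" "$file"
> }
> ```
>
> Assuming the usual Spring Boot layout, you would run `set_property src/main/resources/application.properties spring.ai.mcp.server.protocol STREAMABLE` from the project root.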

> [tab] Kotlin
>
> > [!NOTE]
> >
> > This server uses MCP protocol version 2025-11-25, as supported by the latest stable release of the Kotlin SDK. Clients that also support that version can connect to it, but clients that support only 2026-07-28 cannot. See [backward compatibility](/specification/2026-07-28/basic/versioning#backward-compatibility-with-initialization-based-versions).
>
> Let's get started with building our weather server! [You can find the complete code for what we'll be building here.](https://github.com/modelcontextprotocol/kotlin-sdk/tree/main/samples/weather-stdio-server)
>
> ### Prerequisite knowledge
>
> This quickstart assumes you have familiarity with:
>
> * Kotlin
> * LLMs like Claude
>
> ### Logging in MCP Servers
>
> When implementing MCP servers, be careful about how you handle logging:
>
> **For STDIO-based servers:** Never use `println()`, as it writes to standard output (stdout) by default. Writing to stdout will corrupt the JSON-RPC messages and break your server.
>
> **For HTTP-based servers:** Standard output logging is fine since it doesn't interfere with HTTP responses.
>
> ### Best Practices
>
> * Use a logging library that writes to stderr or files. For example, `slf4j-simple` writes to stderr by default.
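>
> One rough way to spot stray output is to look for stdout lines that are not JSON-RPC messages. The sketch below uses two hypothetical stand-ins for a server (`clean_server` and `noisy_server`) and assumes one JSON object per line, which is how STDIO messages are framed.
>
> ```bash theme={null}
> # Hypothetical server that logs to stderr and keeps stdout for JSON-RPC
> clean_server() {
>   echo "starting weather server" >&2
>   echo '{"jsonrpc":"2.0","id":1,"result":{}}'
> }
>
> # Hypothetical server that logs to stdout, as println() would
> noisy_server() {
>   echo "starting weather server"
>   echo '{"jsonrpc":"2.0","id":1,"result":{}}'
> }
>
> # Print every input line that does not start with "{"
> stray_stdout() {
>   grep -v '^{' || true
> }
>
> clean_server 2>/dev/null | stray_stdout   # prints nothing
> noisy_server 2>/dev/null | stray_stdout   # prints "starting weather server"
> ```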
>
> ### System requirements
>
> * JDK 17 or higher installed.
>
> ### Set up your environment
>
> First, install `java` and `gradle` if you haven't already.
> You can download `java` from the [official Oracle JDK website](https://www.oracle.com/java/technologies/downloads/) and `gradle` from the [Gradle installation page](https://gradle.org/install/).
> Verify your `java` installation:
>
> ```bash theme={null}
> java --version
> ```
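>
> To check the JDK 17 requirement from a script, you can parse the major version from that output. This sketch assumes the first line looks like `openjdk 17.0.9 2023-10-17`, with the version in the second field; `java_major` is a hypothetical helper.
>
> ```bash theme={null}
> # Hypothetical helper: read `java --version` output and print the major version.
> # Assumes the version is the second field of the first line.
> java_major() {
>   awk 'NR == 1 { split($2, v, "."); print v[1] + 0 }'
> }
>
> major=0
> if command -v java >/dev/null 2>&1; then
>   major=$(java --version 2>/dev/null | java_major)
> fi
>
> if [ "${major:-0}" -ge 17 ]; then
>   echo "JDK $major found"
> else
>   echo "JDK 17 or higher not found" >&2
> fi
> ```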
>
> Now, create and set up your project:
>
> ```bash macOS/Linux theme={null}
> # Create a new directory for our project
> mkdir weather
> cd weather
>
> # Initialize a new Kotlin project
> gradle init
> ```
>
> ```powershell Windows theme={null}
> # Create a new directory for our project
> md weather
> cd weather
>
> # Initialize a new Kotlin project
> gradle init
> ```
>
> When `gradle init` prompts you, select **Application** as the project type and **Kotlin** as the programming language.
>
> Alternatively, you can create a Kotlin application using the [IntelliJ IDEA project wizard](https://kotlinlang.org/docs/jvm-get-started.html).
>
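> After creating the project, replace the contents of your `build.gradle.kts` with the following. If `gradle init` placed the application in an `app/` subproject, edit `app/build.gradle.kts` instead, and expect build output under `app/build/`: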
>
> ```kotlin build.gradle.kts theme={null}
> // Check latest versions at https://github.com/modelcontextprotocol/kotlin-sdk/releases
> val mcpVersion = "0.16.0"
> val ktorVersion = "3.2.3"
> val slf4jVersion = "2.0.17"
>
> plugins {
>     kotlin("jvm") version "2.3.20"
>     kotlin("plugin.serialization") version "2.3.20"
>     id("com.gradleup.shadow") version "8.3.9"
>     application
> }
>
> repositories {
>     mavenCentral()
> }
>
> application {
>     mainClass.set("MainKt")
> }
>
> dependencies {
>     implementation("io.modelcontextprotocol:kotlin-sdk:$mcpVersion")
>     implementation("io.ktor:ktor-client-content-negotiation:$ktorVersion")
>     implementation("io.ktor:ktor-serialization-kotlinx-json:$ktorVersion")
>     implementation("io.ktor:ktor-client-cio:$ktorVersion")
>     implementation("org.slf4j:slf4j-simple:$slf4jVersion")
> }
> ```
>
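> This build file declares no test dependencies, so delete any sample tests the project generator created. Then verify that everything is set up correctly: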
>
> ```bash theme={null}
> ./gradlew build
> ```
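>
> Kotlin compiles top-level functions in a package-less `Main.kt` into the class `MainKt`, which is the `mainClass` configured above. The sketch below prints where that file belongs; `main_kt_path` is a hypothetical helper, and it assumes the project has exactly one `build.gradle.kts`, either in the root or one directory down.
>
> ```bash theme={null}
> # Hypothetical helper: print the expected location of Main.kt under project dir $1.
> # Assumes a single build.gradle.kts at depth 1 or 2.
> main_kt_path() {
>   local build_file
>   build_file=$(find "$1" -maxdepth 2 -name build.gradle.kts | head -n 1)
>   [ -n "$build_file" ] || return 1
>   echo "$(dirname "$build_file")/src/main/kotlin/Main.kt"
> }
>
> main_kt_path . || echo "no build.gradle.kts found" >&2
> ```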
>
> Now let's dive into building your server.
>
> ## Building your server
>
> ### Setting up the instance
>
> Add a server initialization function to `Main.kt`. Leave out the `package` declaration so the file matches the `MainKt` main class:
>
> ```kotlin theme={null}
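> // SDK import paths are assumed; check them against your kotlin-sdk version.
> import io.ktor.utils.io.streams.asInput
> import io.modelcontextprotocol.kotlin.sdk.server.Server
> import io.modelcontextprotocol.kotlin.sdk.server.ServerOptions
> import io.modelcontextprotocol.kotlin.sdk.server.StdioServerTransport
> import io.modelcontextprotocol.kotlin.sdk.types.Implementation
> import io.modelcontextprotocol.kotlin.sdk.types.ServerCapabilities
> import kotlinx.coroutines.Job
> import kotlinx.coroutines.runBlocking
> import kotlinx.io.asSink
> import kotlinx.io.buffered
>
> fun runMcpServer() {
>     val server = Server(
>         Implementation(
>             name = "weather",
>             version = "1.0.0",
>         ),
>         ServerOptions(
>             capabilities = ServerCapabilities(tools = ServerCapabilities.Tools(listChanged = true)),
>         ),
>     )
>
>     // Register tools on the server here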
>
>     val transport = StdioServerTransport(
>         System.`in`.asInput(),
>         System.out.asSink().buffered(),
>     )
>
>     // Keep the process alive until the client closes the session
>     runBlocking {
>         val session = server.createSession(transport)
>         val done = Job()
>         session.onClose {
>             done.complete()
>         }
>         done.join()
>     }
> }
> ```
>
> ### Weather API helper functions
>
> Next, let's add functions that query the National Weather Service (NWS) API, along with data classes for its responses:
>
> ```kotlin theme={null}
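> // Place these imports at the top of the file
> import io.ktor.client.HttpClient
> import io.ktor.client.call.body
> import io.ktor.client.engine.cio.CIO
> import io.ktor.client.plugins.contentnegotiation.ContentNegotiation
> import io.ktor.client.plugins.defaultRequest
> import io.ktor.client.request.get
> import io.ktor.client.request.headers
> import io.ktor.http.ContentType
> import io.ktor.http.contentType
> import io.ktor.serialization.kotlinx.json.json
> import kotlinx.serialization.Serializable
> import kotlinx.serialization.json.Json
>
> // Shared HTTP client preconfigured for the NWS API
> val httpClient = HttpClient(CIO) {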
>     defaultRequest {
>         url("https://api.weather.gov")
>         headers {
>             append("Accept", "application/geo+json")
>             append("User-Agent", "WeatherApiClient/1.0")
>         }
>         contentType(ContentType.Application.Json)
>     }
>     install(ContentNegotiation) {
>         json(Json { ignoreUnknownKeys = true })
>     }
> }
>
> // Extension function to fetch weather alerts for a given state
> suspend fun HttpClient.getAlerts(state: String): List<String> {
>     val alerts = this.get("/alerts/active/area/${state.uppercase()}").body<AlertsResponse>()
>     return alerts.features.map { feature ->
>         """
>             Event: ${feature.properties.event}
>             Area: ${feature.properties.areaDesc}
>             Severity: ${feature.properties.severity}
>             Status: ${feature.properties.status}
>             Headline: ${feature.properties.headline}
>         """.trimIndent()
>     }
> }
>
> // Extension function to fetch forecast information for given latitude and longitude
> suspend fun HttpClient.getForecast(latitude: Double, longitude: Double): List<String> {
>     val points = this.get("/points/$latitude,$longitude").body<PointsResponse>()
>     val forecastUrl = points.properties.forecast ?: error("No forecast URL available")
>     val forecast = this.get(forecastUrl).body<ForecastResponse>()
>     return forecast.properties.periods.map { period ->
>         """
>             ${period.name}:
>             Temperature: ${period.temperature}°${period.temperatureUnit}
>             Wind: ${period.windSpeed} ${period.windDirection}
>             ${period.shortForecast}
>         """.trimIndent()
>     }
> }
>
> @Serializable
> data class PointsResponse(val properties: PointsProperties)
>
> @Serializable
> data class PointsProperties(val forecast: String? = null)
>
> @Serializable
> data class ForecastResponse(val properties: ForecastProperties)
>
> @Serializable
> data class ForecastProperties(val periods: List<ForecastPeriod> = emptyList())
>
> @Serializable
> data class ForecastPeriod(
>     val name: String? = null,
>     val temperature: Int? = null,
>     val temperatureUnit: String? = null,
>     val windSpeed: String? = null,
>     val windDirection: String? = null,
>     val shortForecast: String? = null,
> )
>
> @Serializable
> data class AlertsResponse(val features: List<AlertFeature> = emptyList())
>
> @Serializable
> data class AlertFeature(val properties: AlertProperties)
>
> @Serializable
> data class AlertProperties(
>     val event: String? = null,
>     val areaDesc: String? = null,
>     val severity: String? = null,
>     val status: String? = null,
>     val headline: String? = null,
> )
> ```
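>
> `getForecast` makes two requests: `/points/{latitude},{longitude}` returns a forecast URL, and a second request fetches that URL. To inspect the raw responses, you can replay the same steps with `curl`. This is a rough sketch with hypothetical helper names, and it extracts the URL with a text match instead of a JSON parser.
>
> ```bash theme={null}
> NWS_BASE="https://api.weather.gov"
>
> # Hypothetical helper: GET a URL with the same headers as httpClient
> nws_get() {
>   curl -fsSL -H "Accept: application/geo+json" -H "User-Agent: WeatherApiClient/1.0" "$1"
> }
>
> # Hypothetical helper: print the value of the first "forecast" field on stdin
> forecast_url() {
>   grep -o '"forecast": *"[^"]*"' | head -n 1 | cut -d '"' -f 4
> }
>
> # Step 1 resolves the point to a forecast URL, step 2 fetches it
> get_forecast_json() {
>   local url
>   url=$(nws_get "$NWS_BASE/points/$1,$2" | forecast_url)
>   if [ -z "$url" ]; then
>     echo "No forecast URL available" >&2
>     return 1
>   fi
>   nws_get "$url"
> }
> ```
>
> For example, `get_forecast_json 47.6062 -122.3321` should print the JSON that `ForecastResponse` decodes.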
>
> ### Implementing tool execution
>
> Each tool's handler runs that tool's logic. Add the following registrations inside `runMcpServer()`, at the comment that marks where to register tools:
>
> ```kotlin theme={null}
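> // Place these imports at the top of the file (SDK paths are assumed; check your kotlin-sdk version)
> import io.modelcontextprotocol.kotlin.sdk.types.CallToolResult
> import io.modelcontextprotocol.kotlin.sdk.types.TextContent
> import io.modelcontextprotocol.kotlin.sdk.types.ToolSchema
> import kotlinx.serialization.json.buildJsonObject
> import kotlinx.serialization.json.doubleOrNull
> import kotlinx.serialization.json.jsonPrimitive
> import kotlinx.serialization.json.put
> import kotlinx.serialization.json.putJsonObject
>
> // Register weather tools (inside runMcpServer)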
>
> server.addTool(
>     name = "get_alerts",
>     description = "Get weather alerts for a US state. Input is a two-letter US state code (e.g. CA, NY)",
>     inputSchema = ToolSchema(
>         properties = buildJsonObject {
>             putJsonObject("state") {
>                 put("type", "string")
>                 put("description", "Two-letter US state code (e.g. CA, NY)")
>             }
>         },
>         required = listOf("state"),
>     ),
> ) { request ->
>     val state = request.arguments?.get("state")?.jsonPrimitive?.content
>         ?: return@addTool CallToolResult(
>             content = listOf(TextContent("The 'state' parameter is required.")),
>             isError = true,
>         )
>
>     val alerts = httpClient.getAlerts(state)
>     CallToolResult(content = alerts.map { TextContent(it) })
> }
>
> server.addTool(
>     name = "get_forecast",
>     description = "Get weather forecast for a location. Note: only US locations are supported by the NWS API.",
>     inputSchema = ToolSchema(
>         properties = buildJsonObject {
>             putJsonObject("latitude") {
>                 put("type", "number")
>                 put("description", "Latitude of the location")
>             }
>             putJsonObject("longitude") {
>                 put("type", "number")
>                 put("description", "Longitude of the location")
>             }
>         },
>         required = listOf("latitude", "longitude"),
>     ),
> ) { request ->
>     val latitude = request.arguments?.get("latitude")?.jsonPrimitive?.doubleOrNull
>     val longitude = request.arguments?.get("longitude")?.jsonPrimitive?.doubleOrNull
>     if (latitude == null || longitude == null) {
>         return@addTool CallToolResult(
>             content = listOf(TextContent("The 'latitude' and 'longitude' parameters are required.")),
>             isError = true,
>         )
>     }
>
>     val forecast = httpClient.getForecast(latitude, longitude)
>     CallToolResult(content = forecast.map { TextContent(it) })
> }
> ```
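>
> To see what `request.arguments` holds, it can help to look at the `tools/call` messages a client sends for these schemas. The sketch below only prints such messages; `tool_call` is a hypothetical helper, and the ids and argument values are illustrative.
>
> ```bash theme={null}
> # Hypothetical helper: print a tools/call request from an id, a tool name, and a JSON arguments object
> tool_call() {
>   printf '{"jsonrpc":"2.0","id":%d,"method":"tools/call","params":{"name":"%s","arguments":%s}}\n' "$1" "$2" "$3"
> }
>
> tool_call 1 get_alerts '{"state":"CA"}'
> tool_call 2 get_forecast '{"latitude":47.6062,"longitude":-122.3321}'
>
> # Omits the required "state" argument
> tool_call 3 get_alerts '{}'
> ```
>
> The third message is the case the `isError = true` branch of `get_alerts` guards against.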
>
> ### Running the server
>
> Finally, implement the main function to run the server:
>
> ```kotlin theme={null}
> fun main() = runMcpServer()
> ```
>
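> During development, you can check that the server compiles and starts by running it through Gradle. By default, the `run` task does not forward stdin to the application, so use the JAR when you need to exchange messages with the server: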
>
> ```bash theme={null}
> ./gradlew run
> ```
>
> For production use, build the shadow JAR (a single JAR that bundles all dependencies) and run it:
>
> ```bash theme={null}
> ./gradlew build
> java -jar build/libs/weather-all.jar
> ```
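>
> As a quick smoke test, you can pipe the initialization handshake and a `tools/list` request into the JAR by hand. This is a minimal sketch: the `smoke-test` client name is made up, and the fixed delay stands in for actually waiting on each response.
>
> ```bash theme={null}
> # Hypothetical helper: emit initialize, the initialized notification, and tools/list.
> # $1 is the pause in seconds (default 3, an arbitrary choice).
> handshake() {
>   local delay="${1:-3}"
>   echo '{"jsonrpc":"2.0","id":1,"method":"initialize","params":{"protocolVersion":"2025-11-25","capabilities":{},"clientInfo":{"name":"smoke-test","version":"0.0.1"}}}'
>   sleep "$delay"
>   echo '{"jsonrpc":"2.0","method":"notifications/initialized"}'
>   echo '{"jsonrpc":"2.0","id":2,"method":"tools/list"}'
>   # Keep stdin open long enough for the server to reply
>   sleep "$delay"
> }
>
> JAR=build/libs/weather-all.jar
> if [ -f "$JAR" ]; then
>   handshake | java -jar "$JAR"
> else
>   echo "$JAR not found; build it first" >&2
> fi
> ```
>
> The response with `"id":2` should list `get_alerts` and `get_forecast`. Press Ctrl+C if the process does not exit on its own.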
>
> Let's now test your server from an existing MCP host, Claude for Desktop.
>
> ## Testing your server with Claude for Desktop
>
> First, make sure you have Claude for Desktop installed. [You can install the latest version here.](https://claude.ai/download) If you already have Claude for Desktop, **make sure it's updated to the latest version.**
>
> Next, configure Claude for Desktop for the MCP servers you want to use.
> Open the Claude for Desktop configuration file in a text editor (on macOS, `~/Library/Application Support/Claude/claude_desktop_config.json`).
> Create the file if it doesn't exist.
>
> For example, if you have [VS Code](https://code.visualstudio.com/) installed:
>
> ```bash Linux theme={null}
> code ~/.config/Claude/claude_desktop_config.json
> ```
>
> ```bash macOS theme={null}
> code ~/Library/Application\ Support/Claude/claude_desktop_config.json
> ```
>
> ```powershell Windows theme={null}
> code $env:AppData\Claude\claude_desktop_config.json
> ```
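>
> On macOS or Linux, you could also resolve the path and create the file from a shell. This sketch reuses the paths shown above; both function names are hypothetical, and it leaves an existing file untouched.
>
> ```bash theme={null}
> # Hypothetical helper: map `uname -s` output to the config path
> claude_config_path() {
>   case "$1" in
>     Darwin) echo "$HOME/Library/Application Support/Claude/claude_desktop_config.json" ;;
>     Linux) echo "$HOME/.config/Claude/claude_desktop_config.json" ;;
>     *) echo "unsupported platform: $1" >&2; return 1 ;;
>   esac
> }
>
> # Hypothetical helper: create the file with an empty mcpServers object if it is missing
> ensure_config() {
>   mkdir -p "$(dirname "$1")"
>   [ -f "$1" ] || echo '{"mcpServers": {}}' > "$1"
> }
> ```
>
> With both functions defined, run `ensure_config "$(claude_config_path "$(uname -s)")"`.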
>
> Then add your servers under the `mcpServers` key.
> The MCP UI elements only show up in Claude for Desktop if at least one server is properly configured.
>
> In this case, we'll add our single weather server like so:
>
> ```json macOS/Linux theme={null}
> {
>   "mcpServers": {
>     "weather": {
>       "command": "java",
>       "args": [
>         "-jar",
>         "/ABSOLUTE/PATH/TO/PARENT/FOLDER/weather/build/libs/weather-all.jar"
>       ]
>     }
>   }
> }
> ```
>
> ```json Windows theme={null}
> {
>   "mcpServers": {
>     "weather": {
>       "command": "java",
>       "args": [
>         "-jar",
>         "C:\\PATH\\TO\\PARENT\\FOLDER\\weather\\build\\libs\\weather-all.jar"
>       ]
>     }
>   }
> }
> ```
>
> This tells Claude for Desktop:
>
> 1. That there's an MCP server named "weather"
> 2. To launch it by running `java -jar /ABSOLUTE/PATH/TO/PARENT/FOLDER/weather/build/libs/weather-all.jar`
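>
> To avoid typing the absolute path by hand on macOS or Linux, you could generate this entry from the build output. The sketch assumes a single `*-all.jar` under `build/libs` and a path with no quotes or backslashes; `weather_config` is a hypothetical helper.
>
> ```bash theme={null}
> # Hypothetical helper: print a config entry pointing at the shadow JAR under project dir $1
> weather_config() {
>   local root jar
>   root=$(cd "$1" && pwd) || return 1
>   # Searching from an absolute root makes find print absolute paths
>   jar=$(find "$root" -path '*/build/libs/*-all.jar' | head -n 1)
>   if [ -z "$jar" ]; then
>     echo "no shadow JAR found under $root" >&2
>     return 1
>   fi
>   printf '{\n  "mcpServers": {\n    "weather": {\n      "command": "java",\n      "args": ["-jar", "%s"]\n    }\n  }\n}\n' "$jar"
> }
> ```
>
> Run `weather_config .` from the `weather` directory and copy the output into your configuration, merging it with any servers already listed.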
>
> Save the file, and restart **Claude for Desktop**.

### Test with commands

Ask Claude for Desktop these questions. It should call the tools in your `weather` server:

* What's the weather in Sacramento?
* What are the active weather alerts in Texas?

![](https://mintcdn.com/mcp/4ZXF1PrDkEaJvXpn/images/current-weather.png?fit=max\&auto=format\&n=4ZXF1PrDkEaJvXpn\&q=85\&s=dce7b2f8a06c20ba358e4bd2e75fa4c7)

![](https://mintcdn.com/mcp/4ZXF1PrDkEaJvXpn/images/weather-alerts.png?fit=max\&auto=format\&n=4ZXF1PrDkEaJvXpn\&q=85\&s=c4762bf2bd84a8781846d2965af3e4a4)

If it doesn't, see [Troubleshooting](#troubleshooting).

> [!NOTE]
>
> Since the data comes from the US National Weather Service, the queries only work for US locations.

## What's happening under the hood

When you ask a question:

1. The client sends your question to Claude
2. Claude analyzes the available tools and decides which one(s) to use
3. The client executes the chosen tool(s) through the MCP server
4. The results are sent back to Claude
5. Claude formulates a natural language response
6. The response is displayed to you!
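
The steps above can be sketched as a toy pipeline. Every function here is a hypothetical stub: a keyword match stands in for Claude's tool selection, and a fixed string stands in for the MCP server's result. It only illustrates which party handles each step.

```bash theme={null}
# Step 2 (Claude): hypothetical keyword match instead of real tool selection
choose_tool() {
  case "$1" in
    *alert*) echo get_alerts ;;
    *) echo get_forecast ;;
  esac
}

# Step 3 (MCP server): hypothetical stub that returns a placeholder result
call_tool() {
  echo "result of $1"
}

# Step 5 (Claude): hypothetical stub that wraps the tool result in a sentence
compose_answer() {
  echo "Answer based on $1"
}

# The client passes data between Claude and the server (steps 1, 3, 4 and 6)
ask() {
  local tool result
  tool=$(choose_tool "$1")
  result=$(call_tool "$tool")
  compose_answer "$result"
}

ask "What are the active weather alerts in Texas?"   # prints "Answer based on result of get_alerts"
```

Note that Claude never calls the server directly; the client executes the tool and relays the result.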

## Troubleshooting

> [accordion] Claude for Desktop Integration Issues
>
> **Getting logs from Claude for Desktop**
>
> Claude for Desktop writes MCP-related logs to `~/Library/Logs/Claude` (macOS) or `~/.config/Claude/logs/` (Linux):
>
> * `mcp.log` contains general logging about MCP connections and connection failures.
> * Files named `mcp-server-SERVERNAME.log` contain the stderr output from the named server. Stdio servers may use stderr for all their logging, so these files are not limited to errors.
>
> Run the following command to show recent log lines and follow new ones as they arrive:
>
> ```bash macOS theme={null}
> # Check Claude's logs for errors
> tail -n 20 -f ~/Library/Logs/Claude/mcp*.log
> ```
>
> ```bash Linux theme={null}
> # Check Claude's logs for errors
> tail -n 20 -f ~/.config/Claude/logs/mcp*.log
> ```
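>
> Because these files also hold routine output, filtering them can save time. This sketch uses a hypothetical `mcp_log_errors` helper, and its keyword list is an assumption that may miss failures worded differently.
>
> ```bash theme={null}
> # Hypothetical helper: print the last 20 matching lines from mcp*.log in directory $1,
> # each prefixed with its file name. The keywords are an assumption.
> mcp_log_errors() {
>   grep -iHE 'error|exception|fail' "$1"/mcp*.log | tail -n 20
> }
> ```
>
> For example, run `mcp_log_errors ~/Library/Logs/Claude` on macOS or `mcp_log_errors ~/.config/Claude/logs` on Linux.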
>
> **Server not showing up in Claude**
>
> 1. Check your `claude_desktop_config.json` file syntax
>
> 2. Make sure the path to your project is absolute and not relative
>
> 3. Restart Claude for Desktop completely
>
> > [!WARNING]
> >
> > To properly restart Claude for Desktop, you must fully quit the application:
> >
> > * **Windows**: Right-click the Claude icon in the system tray (which may be hidden in the "hidden icons" menu) and select "Quit" or "Exit".
> > * **macOS**: Use Cmd+Q or select "Quit Claude" from the menu bar.
> > * **Linux**: Right-click the Claude icon in the system tray and select "Quit", or run `pkill -f claude-desktop` from a terminal.
> >
> > Simply closing the window does not fully quit the application, and your MCP server configuration changes will not take effect.
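>
> The syntax and path checks can be partly scripted on macOS or Linux. This is a heuristic sketch with hypothetical helper names: it assumes `python3` is installed, and it only flags quoted values that contain a `/` but do not start with one.
>
> ```bash theme={null}
> # Hypothetical helper: exit non-zero if file $1 is not valid JSON (assumes python3)
> check_syntax() {
>   python3 -m json.tool "$1" > /dev/null
> }
>
> # Hypothetical helper: print quoted values that look like relative paths,
> # skipping absolute paths, scoped package names, flags, and URLs
> relative_paths() {
>   grep -oE '"[^"]*/[^"]*"' "$1" | tr -d '"' | grep -vE '^(/|@|-|[a-z]+://)' || true
> }
> ```
>
> Pass the path of your `claude_desktop_config.json` to each function, and replace anything `relative_paths` prints with an absolute path.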
>
> **Tool calls failing silently**
>
> If Claude attempts to use the tools but they fail:
>
> 1. Check Claude's logs for errors
> 2. Verify your server builds and runs without errors
> 3. Try restarting Claude for Desktop
>
> **None of this is working. What do I do?**
>
> See our [debugging guide](/docs/2026-07-28/tools/debugging) for additional debugging tools and more detailed guidance.

> [accordion] Weather API Issues
>
> **Error: Failed to retrieve grid point data**
>
> This usually means one of the following:
>
> 1. The coordinates are outside the US
> 2. The NWS API is having issues
> 3. You're being rate limited
>
> Fix:
>
> * Verify you're using US coordinates
> * Add a small delay between requests
> * Check the NWS API status page
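>
> Retrying with a delay can help separate a temporary problem from bad coordinates. The sketch below uses a hypothetical `retry` helper with a fixed delay; the attempt count and delay are arbitrary choices, not NWS limits.
>
> ```bash theme={null}
> # Hypothetical helper: retry ATTEMPTS DELAY COMMAND...
> # Runs COMMAND up to ATTEMPTS times, sleeping DELAY seconds between failures.
> retry() {
>   local attempts="$1" delay="$2" n=1
>   shift 2
>   until "$@"; do
>     if [ "$n" -ge "$attempts" ]; then
>       return 1
>     fi
>     sleep "$delay"
>     n=$((n + 1))
>   done
> }
> ```
>
> For example, run `retry 3 2 curl -fsSL -H "User-Agent: WeatherApiClient/1.0" https://api.weather.gov/points/47.6062,-122.3321`. If a later attempt succeeds, the cause was likely rate limiting or a brief outage.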
>
> **Error: No active alerts for \[STATE]**
>
> This isn't an error. It means there are no current weather alerts for that state. Try a different state or check again during severe weather.

> [!NOTE]
>
> For more advanced troubleshooting, check out our guide on [Debugging MCP](/docs/2026-07-28/tools/debugging).

## Next steps

> [card] [Building a client](/docs/2026-07-28/develop/build-client)
>
> Learn how to build your own MCP client that can connect to your server

> [card] [Example servers](/examples)
>
> Check out our gallery of official MCP servers and implementations

> [card] [Debugging Guide](/docs/2026-07-28/tools/debugging)
>
> Learn how to effectively debug MCP servers and integrations

> [card] [Build with Agent Skills](/docs/2026-07-28/develop/build-with-agent-skills)
>
> Use agent skills to guide AI coding assistants through server design