# Build with Agent Skills
Source: https://modelcontextprotocol.io/docs/2026-07-28/develop/build-with-agent-skills

Use agent skills to guide AI coding assistants through MCP server design and implementation

[Agent skills](https://agentskills.io/home) are portable instruction sets that
give AI coding assistants domain knowledge for a task. For MCP development,
they encode the design decisions (deployment model, tool patterns, auth) so
your agent can interrogate your use case and scaffold a server that fits.
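
To make "portable instruction set" concrete, here is a minimal sketch of a skill
on disk, assuming the usual layout of a `SKILL.md` file with `name` and
`description` frontmatter plus optional supporting files. The skill name
`weather-mcp-notes` and all of its contents are hypothetical, not one of the
reference skills.

```bash
# Hypothetical skill, created in a throwaway directory for illustration.
skill_dir="$(mktemp -d)/weather-mcp-notes"
mkdir -p "$skill_dir/references"

# The frontmatter says what the skill is for; the body holds the instructions.
cat > "$skill_dir/SKILL.md" <<'EOF'
---
name: weather-mcp-notes
description: Design notes for an MCP server that wraps a weather API. Use when building or changing that server.
---

1. Ask which operations the server must expose before writing any code.
2. Read references/auth.md only if the upstream API requires OAuth.
EOF

# Supporting material lives in a separate file so it is read only when needed.
cat > "$skill_dir/references/auth.md" <<'EOF'
Store upstream tokens on the server and never return them in tool results.
EOF
```

Keeping `SKILL.md` short and moving detail into `references/` means the agent
spends context on the auth notes only when the task calls for them.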

## Available skills

A reference set of MCP development skills is available as the
[`mcp-server-dev` plugin](https://github.com/anthropics/claude-plugins-official/tree/main/plugins/mcp-server-dev).
It provides three skills that work together:

| Skill | Purpose |
| - | - |
| `build-mcp-server` | Entry point. Interrogates the use case, picks a deployment model and tool-design pattern, and routes to the specialized skills. |
| `build-mcp-app` | Adds interactive UI widgets (forms, pickers, dashboards) rendered inline in chat. |
| `build-mcpb` | Packages a local stdio server with its runtime so users can install it without Node or Python. |

Each skill ships a `SKILL.md` file plus a `references/` folder of supporting
material (auth flows, tool-design patterns, widget templates, manifest schemas)
that the agent reads on demand. The files follow the open Agent Skills format
and work with any agent that implements it. For example, to install them in
Claude Code, enter these slash commands at its prompt:

```bash
/plugin marketplace add anthropics/claude-plugins-official
/plugin install mcp-server-dev
```

For other agents, check your skills or extensions catalog, or clone the
repository and copy the
[skill directories](https://github.com/anthropics/claude-plugins-official/tree/main/plugins/mcp-server-dev/skills)
(`SKILL.md` plus `references/`) into your agent's skills location.
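
A minimal sketch of the manual install, assuming your agent expects one
subdirectory per skill. The helper names `copy_skills` and `install_mcp_skills`
are hypothetical, and the destination directory depends on your agent.

```bash
# Hypothetical helper: copy each subdirectory of $1 that has a SKILL.md into $2.
copy_skills() {
  src=$1
  dest=$2
  mkdir -p "$dest" || return 1
  for dir in "$src"/*/; do
    [ -f "${dir}SKILL.md" ] || continue       # skip anything that is not a skill
    cp -R "${dir%/}" "$dest/" || return 1     # -R brings references/ along
  done
}

# Hypothetical helper: shallow-clone the repository, copy the skills into $1,
# then delete the clone.
install_mcp_skills() {
  tmp=$(mktemp -d) || return 1
  git clone --depth 1 \
    https://github.com/anthropics/claude-plugins-official.git "$tmp" &&
    copy_skills "$tmp/plugins/mcp-server-dev/skills" "$1"
  rc=$?
  rm -rf "$tmp"
  return "$rc"
}
```

Run `install_mcp_skills` with your agent's skills location as its only argument.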

## Start a build

With the skills installed, ask your agent to help you build an MCP server. The
entry skill triggers on natural-language requests, or you can invoke it
directly using your agent's skill-invocation syntax.

The skill runs a short discovery phase before writing any code. Expect
questions about:

* **What it connects to**: a cloud API, a local process, the filesystem, or hardware
* **Who will use it**: just you, your team, or anyone who installs it
* **How many actions it exposes**: a handful of operations or a wrapper around a large API
* **How users interact with it**: plain text results, structured input via
  [elicitation](/specification/2026-07-28/client/elicitation), or rich UI widgets
* **Upstream auth**: API keys, OAuth 2.0, or none

If your opening message already answers these questions, the agent skips ahead to the
recommendation.
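
As a sketch, an opening message that covers all five discovery topics might look
like this. The issue-tracker scenario and every detail in it are hypothetical,
and the one-line-per-topic layout is a convenience, not a required format.

```bash
# Hypothetical brief with one line per discovery topic.
brief=$(cat <<'EOF'
Help me build an MCP server.
- Connects to: the cloud REST API of our issue tracker
- Users: everyone on my team
- Actions: search issues, read an issue, create an issue, add a comment
- Interaction: plain text results, no widgets
- Upstream auth: OAuth 2.0
EOF
)

# Print the brief so it can be pasted into any agent.
printf '%s\n' "$brief"
```

With Claude Code, `claude "$brief"` starts a session with the brief as the first
message.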

## Deployment paths

Based on discovery, the skill recommends one of four paths and scaffolds
accordingly:

**Remote [Streamable HTTP](/specification/2026-07-28/basic/transports/streamable-http)**
is the default for anything wrapping a cloud API. Users have nothing to install,
one deployment serves everyone, and OAuth flows work because the server can
handle redirects and token storage. The reference skill includes scaffolds for
Cloudflare Workers and portable Express/FastMCP setups.
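
To show roughly what a client needs to reach a remote server, here is a minimal
sketch that posts one JSON-RPC message with `curl`. The helper name `mcp_post`,
the URL, and bearer-token auth are assumptions. The transport specification
requires request metadata headers on each POST, so the sketch sends
`MCP-Protocol-Version` and `Mcp-Method` and puts `_meta` in the request params.

```bash
# Hypothetical helper: POST one JSON-RPC message to a Streamable HTTP endpoint.
# Assumes bearer-token auth. A resources/read request also carries Mcp-Name.
mcp_post() {
  url=$1
  token=$2
  method=$3
  body=$4
  # --data makes this a POST. The Accept header lists both reply types because
  # the server may answer with a JSON object or an event stream, and
  # --no-buffer prints streamed events as they arrive.
  curl --silent --show-error --no-buffer "$url" \
    --header "Content-Type: application/json" \
    --header "Accept: application/json, text/event-stream" \
    --header "MCP-Protocol-Version: 2026-07-28" \
    --header "Mcp-Method: $method" \
    --header "Authorization: Bearer $token" \
    --data "$body"
}

# Usage, with a placeholder URL and token:
#   mcp_post https://example.com/mcp "$TOKEN" tools/list \
#     '{"jsonrpc":"2.0","id":1,"method":"tools/list","params":{"_meta":{
#       "io.modelcontextprotocol/protocolVersion":"2026-07-28",
#       "io.modelcontextprotocol/clientInfo":{"name":"ExampleClient","version":"1.0.0"},
#       "io.modelcontextprotocol/clientCapabilities":{}}}}'
```

The client side reduces to a URL and a credential, which is why this path needs
no local install.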

**[MCP apps](/extensions/apps/overview)** extend a server with interactive
widgets rendered in chat, such as searchable pickers, charts, and live
dashboards. The skill hands off to `build-mcp-app` when
[elicitation's](/specification/2026-07-28/client/elicitation) flat-form constraints
don't fit.
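
One way to picture the flat-form constraint is to compare two input schemas.
This sketch assumes "flat" means a single top-level object with no objects
nested inside it. Both schemas and the `is_flat` helper are hypothetical, and
the check is a rough text count rather than real schema validation.

```bash
# Hypothetical helper: succeeds if the schema declares exactly one object type.
# This counts text matches; it does not parse or validate the JSON.
is_flat() {
  count=$(printf '%s\n' "$1" | grep -o '"type": *"object"' | wc -l)
  [ "$count" -eq 1 ]
}

# One object with primitive fields: a simple form can collect this.
flat='{"type": "object", "properties": {
  "title": {"type": "string"},
  "urgent": {"type": "boolean"}}}'

# A list of objects: the input has a second level of structure.
nested='{"type": "object", "properties": {
  "rows": {"type": "array", "items": {"type": "object", "properties": {
    "sku": {"type": "string"},
    "qty": {"type": "number"}}}}}}'

if is_flat "$flat"; then echo "flat: elicitation may be enough"; fi
if ! is_flat "$nested"; then echo "nested: consider an MCP app"; fi
```

Nesting is only one signal. Searchable pickers, charts, and live dashboards call
for a widget even when the final input is flat.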

**[MCP Bundles (MCPB)](https://github.com/modelcontextprotocol/mcpb)** package a
local server together with its runtime as a single `.mcpb` archive, so users
can install it without setting up Node or Python. Use this path when the server
must touch the user's machine: reading local files, driving desktop apps, or
talking to localhost services. The skill hands off to `build-mcpb`.
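
A minimal sketch of a bundle's source directory, assuming the server is compiled
to a self-contained binary so that no separate runtime is needed. The name
`notes-server` and the author are placeholders.

```bash
# Hypothetical bundle layout; the compiled binary goes in server/notes-server.
bundle_dir="$(mktemp -d)/notes-server"
mkdir -p "$bundle_dir/server"

# The quoted heredoc keeps ${__dirname} literal so the
# host application, not this shell, substitutes the install directory.
cat > "$bundle_dir/manifest.json" <<'EOF'
{
  "manifest_version": "0.4",
  "name": "notes-server",
  "version": "0.1.0",
  "description": "Reads notes from a local folder",
  "author": { "name": "Example Author" },
  "server": {
    "type": "binary",
    "entry_point": "server/notes-server",
    "mcp_config": {
      "command": "${__dirname}/server/notes-server",
      "args": []
    }
  }
}
EOF
```

Once the binary is in place, running the MCPB CLI's `mcpb pack` in that
directory should produce the `.mcpb` archive.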

**Local [stdio](/specification/2026-07-28/basic/transports/stdio)** remains available
for prototyping. The skill notes how to upgrade to MCPB when you're ready to
distribute.
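
The four paths can be summarized as a small decision function. This is one
reading of the guidance, not the skill's actual logic: the `recommend_path`
helper, its three arguments, and the order of the checks are all assumptions.

```bash
# Hypothetical helper and inputs:
#   $1  needs the user's machine: yes | no
#   $2  stage:                    prototype | distribute
#   $3  interaction:              text | elicitation | widgets
recommend_path() {
  if [ "$1" = no ]; then
    choice="remote Streamable HTTP"   # default for wrapping a cloud API
  elif [ "$2" = prototype ]; then
    choice="local stdio"              # upgrade to MCPB before distributing
  else
    choice="MCPB"                     # local server packaged with its runtime
  fi

  # An MCP app extends a server, so it is added on top of the choice above.
  if [ "$3" = widgets ]; then
    choice="$choice + MCP app"
  fi
  printf '%s\n' "$choice"
}

recommend_path no distribute widgets   # remote Streamable HTTP + MCP app
recommend_path yes prototype text      # local stdio
recommend_path yes distribute text     # MCPB
```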

## Next steps

Once your agent scaffolds the server, iterate on tool descriptions and error
handling, then test and ship:

* **[MCP Inspector](/docs/2026-07-28/tools/inspector)**: test your server's
  tools, resources, and prompts interactively
* **[Connect to a client](/docs/2026-07-28/develop/connect-local-servers)**: wire
  your server into an MCP client via local or remote configuration
* **[Publish to the Registry](/registry/quickstart)**: make your server
  discoverable in the MCP Registry