# Connect to local MCP servers
Source: https://modelcontextprotocol.io/docs/2026-07-28/develop/connect-local-servers

Learn how to extend Claude Desktop with local MCP servers to enable file system access and other integrations.

Model Context Protocol (MCP) servers extend AI applications by providing secure, controlled access to local resources and tools. Because many clients support MCP, the same server can be used from different platforms and applications.

This guide shows how to connect to local MCP servers using Claude Desktop as the example client; the concepts apply broadly to other MCP-compatible clients. By the end of this tutorial, Claude will be able to read files on your computer, create new documents, organize folders, and search your file system, all with your explicit permission for each action.

![Claude Desktop with filesystem integration showing file management capabilities](https://mintcdn.com/mcp/4ZXF1PrDkEaJvXpn/images/quickstart-filesystem.png?fit=max\&auto=format\&n=4ZXF1PrDkEaJvXpn\&q=85\&s=629d7e754dc358d71a408d6ce970c1b1)

## Prerequisites

Before starting this tutorial, ensure you have the following installed on your system:

### Claude Desktop

Download and install [Claude Desktop](https://claude.ai/download) for your operating system. Claude Desktop is available for macOS, Windows, and Linux.

If you already have Claude Desktop installed, verify you're running the latest version by clicking the Claude menu and selecting "Check for Updates..."

### Node.js

The Filesystem Server and many other MCP servers require Node.js to run. Verify your Node.js installation by opening a terminal or command prompt and running:

```bash theme={null}
node --version
```

The Filesystem Server requires Node.js 24 or later. If Node.js is not installed, or the reported version is older, download it from [nodejs.org](https://nodejs.org/). We recommend the LTS (Long-Term Support) version for stability.
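
To check the requirement without reading the version string by eye, you can compare the major version number. This is a minimal sketch for macOS and Linux shells; the `node_version_ok` helper is hypothetical, and it assumes `node --version` prints a string such as `v24.1.0`.

```bash theme={null}
# Hypothetical helper: succeeds when version $1 (e.g. "v24.1.0")
# has a major version of at least $2
node_version_ok() {
  major="${1#v}"       # drop the leading "v"
  major="${major%%.*}" # keep only the digits before the first dot
  [ -n "$major" ] && [ "$major" -ge "$2" ]
}

if command -v node >/dev/null 2>&1 && node_version_ok "$(node --version)" 24; then
  echo "Node.js is new enough"
else
  echo "Install Node.js 24 or later"
fi
```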

## Understanding MCP Servers

MCP servers are programs that run on your computer and provide specific capabilities to Claude Desktop through a standardized protocol. Each server exposes tools that Claude can use to perform actions, with your approval. The Filesystem Server we'll install provides tools for:

* Reading file contents and directory structures
* Creating new files and directories
* Moving and renaming files
* Searching for files by name or content

All actions require your explicit approval before execution, ensuring you maintain full control over what Claude can access and modify.
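
To make "exposes tools" concrete, the sketch below prints roughly the kind of JSON-RPC `tools/call` message a client sends to a server once you approve an action. You never need to write this yourself. The `tool_call_message` helper is hypothetical, the `list_directory` tool name and its `path` argument are assumptions about the Filesystem Server, and real messages may carry additional fields.

```bash theme={null}
# Hypothetical helper: prints a simplified tools/call request
# $1 = request id, $2 = tool name, $3 = path argument (not JSON-escaped here)
tool_call_message() {
  printf '{"jsonrpc":"2.0","id":%s,"method":"tools/call","params":{"name":"%s","arguments":{"path":"%s"}}}\n' "$1" "$2" "$3"
}

# Assumed tool name and argument, for illustration only
tool_call_message 1 list_directory /Users/username/Desktop
```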

## Installing the Filesystem Server

To install the server, you configure Claude Desktop to start it automatically whenever the application launches. The configuration lives in a JSON file that tells Claude Desktop which servers to run and how to connect to them.

**1. Open Claude Desktop Settings**

Click the Claude menu in your system's menu bar (not the settings within the Claude window itself) and select "Settings..."

On macOS, this appears in the top menu bar:

![Claude Desktop menu showing Settings option](https://mintcdn.com/mcp/4ZXF1PrDkEaJvXpn/images/quickstart-menu.png?fit=max\&auto=format\&n=4ZXF1PrDkEaJvXpn\&q=85\&s=0c8b57e0e17af3624b6762a3ea944c8e)

This opens the Claude Desktop configuration window, which is separate from your Claude account settings.

**2. Access Developer Settings**

In the Settings window, navigate to the "Developer" tab in the left sidebar. This section contains options for configuring MCP servers and other developer features.

Click the "Edit Config" button to open the configuration file:

![Developer settings showing Edit Config button](https://mintcdn.com/mcp/4ZXF1PrDkEaJvXpn/images/quickstart-developer.png?fit=max\&auto=format\&n=4ZXF1PrDkEaJvXpn\&q=85\&s=0fb595490a2f9e15c0301e771a57446c)

This action creates a new configuration file if one doesn't exist, or opens your existing configuration. The file is located at:

* **macOS**: `~/Library/Application Support/Claude/claude_desktop_config.json`
* **Windows**: `%APPDATA%\Claude\claude_desktop_config.json`
* **Linux**: `~/.config/Claude/claude_desktop_config.json`
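
If you prefer to work from a terminal, the locations above can be resolved from the operating system name, and an existing file can be backed up before you edit it. This is a sketch: the `claude_config_path` helper and the `.bak` suffix are hypothetical, and the Windows branch assumes a bash environment such as Git Bash where `APPDATA` is set.

```bash theme={null}
# Hypothetical helper: maps the output of `uname -s` to the config file path
claude_config_path() {
  case "$1" in
    Darwin) printf '%s\n' "$HOME/Library/Application Support/Claude/claude_desktop_config.json" ;;
    Linux) printf '%s\n' "$HOME/.config/Claude/claude_desktop_config.json" ;;
    MINGW*|MSYS*|CYGWIN*) printf '%s\n' "$APPDATA\\Claude\\claude_desktop_config.json" ;;
    *) return 1 ;; # unknown platform
  esac
}

config="$(claude_config_path "$(uname -s)")"
printf '%s\n' "$config"

# Keep a copy of the current file, if there is one
if [ -f "$config" ]; then
  cp "$config" "$config.bak"
fi
```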

**3. Configure the Filesystem Server**

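If the configuration file is new or empty, replace its contents with the following JSON. If it already defines other servers or settings, add only the `filesystem` entry under `mcpServers` so you don't overwrite them. This configuration tells Claude Desktop to start the Filesystem Server with access to specific directories: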

```json macOS theme={null}
{
  "mcpServers": {
    "filesystem": {
      "command": "npx",
      "args": [
        "-y",
        "@modelcontextprotocol/server-filesystem@2.4.1",
        "/Users/username/Desktop",
        "/Users/username/Downloads"
      ]
    }
  }
}
```

```json Windows theme={null}
{
  "mcpServers": {
    "filesystem": {
      "command": "npx",
      "args": [
        "-y",
        "@modelcontextprotocol/server-filesystem@2.4.1",
        "C:\\Users\\username\\Desktop",
        "C:\\Users\\username\\Downloads"
      ]
    }
  }
}
```

Replace `username` with your actual computer username. On Linux, use the macOS example with your own home directory paths (typically `/home/username/...`). The absolute paths listed in the `args` array specify which directories the Filesystem Server can access. You can change these paths or add more directories as needed.
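
On macOS or Linux, you can let the shell fill in your home directory instead of typing it. This minimal sketch prints the same configuration with absolute paths; the `print_config` helper is hypothetical, and it assumes your folders are named `Desktop` and `Downloads` and that the home path contains no quotes or backslashes.

```bash theme={null}
# Hypothetical helper: prints the config for home directory $1
# Assumes $1 contains no characters that need JSON escaping
print_config() {
  cat <<EOF
{
  "mcpServers": {
    "filesystem": {
      "command": "npx",
      "args": [
        "-y",
        "@modelcontextprotocol/server-filesystem@2.4.1",
        "$1/Desktop",
        "$1/Downloads"
      ]
    }
  }
}
EOF
}

print_config "$HOME"
```

The sketch writes to the terminal rather than to the file, so you can review the output before copying it into `claude_desktop_config.json`.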

> [!TIP]
>
> **Understanding the Configuration**
>
> * `"filesystem"`: A friendly name for the server that appears in Claude Desktop
> * `"command": "npx"`: Uses Node.js's npx tool to run the server
> * `"-y"`: Automatically confirms the installation of the server package
> * `"@modelcontextprotocol/server-filesystem@2.4.1"`: The package name and exact version of the Filesystem Server
> * The remaining arguments: Directories the server is allowed to access

> [!NOTE]
>
> **Pin the Version**
>
> Always specify an exact version, as shown above. Check the package's [npm page](https://www.npmjs.com/package/@modelcontextprotocol/server-filesystem) for the current version, and update the pin when a security fix is released. The pin doesn't cover the package's dependencies. See [Local Server Security](/docs/2026-07-28/tutorials/security/local-server-security#check-provenance-before-you-install).
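
One way to keep track of the pin is to read it back out of the configuration file. This sketch uses a hypothetical `pinned_version` helper and a throwaway sample file; it assumes the package name and version appear together in one quoted string, as in the configuration above.

```bash theme={null}
# Hypothetical helper: prints the pinned version found in file $1
# (prints nothing if the package is listed without a version)
pinned_version() {
  sed -n 's|.*@modelcontextprotocol/server-filesystem@\([^"]*\)".*|\1|p' "$1"
}

# Try it on a temporary sample file
sample="$(mktemp)"
printf '%s\n' '"@modelcontextprotocol/server-filesystem@2.4.1",' > "$sample"
pinned_version "$sample" # prints 2.4.1
rm -f "$sample"
```

Run the helper against your real configuration file and compare the result with the output of `npm view @modelcontextprotocol/server-filesystem version`.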

> [!WARNING]
>
> **Security Consideration**
>
> Only grant access to directories you're comfortable with Claude reading and modifying. The server runs with your user account permissions, so it can perform any file operations you can perform manually.
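
A quick check can catch the most obvious mistake, which is granting access to your entire home directory or one of its parents. The `is_too_broad` helper below is a hypothetical sketch for macOS and Linux; it only compares path strings and does not resolve symbolic links.

```bash theme={null}
# Hypothetical helper: succeeds when absolute path $1 is $HOME or a parent of it
is_too_broad() {
  dir="${1%/}" # drop a trailing slash, so "/" becomes an empty string
  case "$HOME/" in
    "$dir"/*) return 0 ;;
    *) return 1 ;;
  esac
}

for d in "$HOME/Desktop" "$HOME"; do
  if is_too_broad "$d"; then
    printf 'Too broad: %s\n' "$d"
  else
    printf 'Narrower than home: %s\n' "$d"
  fi
done
```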

**4. Restart Claude Desktop**

After saving the configuration file, completely quit Claude Desktop and restart it. The application needs to restart to load the new configuration and start the MCP server.

After the restart, look for the "Add files, connectors, and more /" indicator ![Add files, connectors, and more icon](https://mintcdn.com/mcp/cpXzQjUOzyH0mCNH/images/claude-add-files-connectors-and-more.png?fit=max\&auto=format\&n=cpXzQjUOzyH0mCNH\&q=85\&s=53acf21f6807dd5323b70b84b5d98d8a) in the bottom-left corner of the conversation input box:

![Claude Desktop interface showing MCP server indicator](https://mintcdn.com/mcp/akpggzunDlIcY2im/images/quickstart-slider.png?fit=max\&auto=format\&n=akpggzunDlIcY2im\&q=85\&s=a1ebd4259cff2a7472171885f2edc035)

Click this indicator, hover over "Connectors", and click "Manage connectors". Select "filesystem" from the connector list to view the Filesystem Server's available tools:

![Available filesystem tools in Claude Desktop](https://mintcdn.com/mcp/cpXzQjUOzyH0mCNH/images/quickstart-tools.png?fit=max\&auto=format\&n=cpXzQjUOzyH0mCNH\&q=85\&s=212a63d76daba170d52db0d2f6f582be)

If the Filesystem Server doesn't connect, refer to the [Troubleshooting](#troubleshooting) section for debugging steps.
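
On macOS or Linux, you can also check from a terminal whether Claude Desktop started the server process. This sketch assumes the process command line contains `server-filesystem`; the `find_server_process` helper is hypothetical.

```bash theme={null}
# Hypothetical helper: keeps lines of a process listing that mention the server
# The [s] prevents grep from matching its own command line
find_server_process() {
  grep '[s]erver-filesystem'
}

ps -A -o pid,args | find_server_process || echo "No Filesystem Server process found"
```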

## Using the Filesystem Server

With the Filesystem Server connected, Claude can now interact with your file system. Try these example requests to explore the capabilities:

### File Management Examples

* **"Can you write a poem and save it to my desktop?"** - Claude will compose a poem and create a new text file on your desktop
* **"What work-related files are in my downloads folder?"** - Claude will scan your downloads and identify work-related documents
* **"Please organize all images on my desktop into a new folder called 'Images'"** - Claude will create a folder and move image files into it
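
It can help to know what a request amounts to before you approve it. The image-organizing request corresponds roughly to the operations sketched below, run here against a temporary folder. The `organize_images` helper and the list of image extensions are assumptions for illustration; Claude uses the server's tools rather than this script.

```bash theme={null}
# Hypothetical helper: moves image files in $1 into $1/Images
organize_images() {
  mkdir -p "$1/Images"
  # Assumed set of image extensions
  for f in "$1"/*.png "$1"/*.jpg "$1"/*.jpeg "$1"/*.gif; do
    [ -f "$f" ] || continue  # skip patterns that matched nothing
    mv -n "$f" "$1/Images/"  # -n avoids overwriting existing files
  done
}

demo="$(mktemp -d)"
touch "$demo/photo.png" "$demo/notes.txt"
organize_images "$demo"
ls "$demo/Images" # prints photo.png
rm -rf "$demo"
```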

### How Approval Works

Before executing any file system operation, Claude will request your approval. This ensures you maintain control over all actions:

![Claude requesting approval to perform a file operation](https://mintcdn.com/mcp/4ZXF1PrDkEaJvXpn/images/quickstart-approve.png?fit=max\&auto=format\&n=4ZXF1PrDkEaJvXpn\&q=85\&s=98cc6e9dfe885fbd6e9bfae40601e494)

Review each request carefully before approving. You can always deny a request if you're not comfortable with the proposed action.

## Troubleshooting

If you encounter issues setting up or using the Filesystem Server, these solutions address common problems:

> [accordion] Server not showing up in Claude
>
> 1. Restart Claude Desktop completely
> 2. Check your `claude_desktop_config.json` file syntax
> 3. Make sure the file paths included in `claude_desktop_config.json` are valid and that they are absolute and not relative
> 4. Look at [logs](#getting-logs-from-claude-desktop) to see why the server is not connecting
> 5. In your command line, try manually running the server (replacing `username` as you did in `claude_desktop_config.json`) to see if you get any errors:
>
> ```bash macOS/Linux theme={null}
> npx -y @modelcontextprotocol/server-filesystem@2.4.1 /Users/username/Desktop /Users/username/Downloads
> ```
>
> ```powershell Windows theme={null}
> npx -y @modelcontextprotocol/server-filesystem@2.4.1 C:\Users\username\Desktop C:\Users\username\Downloads
> ```
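
The syntax and path checks in steps 2 and 3 can be automated with the Node.js installation you already have. This is a minimal sketch: the `check_config` helper is hypothetical, and it assumes the server is named `filesystem` and that the directories follow `-y` and the package name in `args`.

```bash theme={null}
# Hypothetical helper: exits non-zero if config file $1 has invalid JSON,
# or if any allowed directory is relative or missing
check_config() {
  node -e '
    const fs = require("fs");
    const path = require("path");
    // JSON.parse throws on a syntax error, which makes node exit non-zero
    const config = JSON.parse(fs.readFileSync(process.argv[1], "utf8"));
    // Assumption: args[0] is "-y" and args[1] is the package name
    const dirs = config.mcpServers.filesystem.args.slice(2);
    let ok = true;
    for (const dir of dirs) {
      if (!path.isAbsolute(dir) || !fs.existsSync(dir)) {
        console.error("Invalid path: " + dir);
        ok = false;
      }
    }
    process.exit(ok ? 0 : 1);
  ' "$1"
}
```

On macOS, for example, run `check_config "$HOME/Library/Application Support/Claude/claude_desktop_config.json" && echo OK`.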

> [accordion] Getting logs from Claude Desktop
>
> Claude Desktop writes MCP-related logs to the following directory:
>
> * macOS: `~/Library/Logs/Claude`
> * Windows: `%APPDATA%\Claude\logs`
> * Linux: `~/.config/Claude/logs`
>
> Within that directory:
>
> * `mcp.log` contains general logging about MCP connections and connection failures.
> * Files named `mcp-server-SERVERNAME.log` contain the stderr output from the named server. Stdio servers may use stderr for all their logging, so these files are not limited to errors.
>
> Run the following command to show recent log lines and follow any new ones (on Windows, the command prints the existing log contents and does not follow new entries):
>
> ```bash macOS theme={null}
> tail -n 20 -f ~/Library/Logs/Claude/mcp*.log
> ```
>
> ```bash Linux theme={null}
> tail -n 20 -f ~/.config/Claude/logs/mcp*.log
> ```
>
> ```powershell Windows theme={null}
> type "$env:AppData\Claude\logs\mcp*.log"
> ```
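
Because the server logs are not limited to errors, filtering them can save time. The sketch below uses a hypothetical `recent_errors` helper; the keyword list is an assumption and may miss failures that are worded differently.

```bash theme={null}
# Hypothetical helper: prints up to 20 lines that look like errors,
# taken from the end of the matches across mcp*.log files in directory $1
recent_errors() {
  # Assumed keywords; -H prefixes each match with its file name
  { grep -iHE 'error|fail|ENOENT' "$1"/mcp*.log 2>/dev/null || true; } | tail -n 20
}

# macOS location; on Linux use "$HOME/.config/Claude/logs"
recent_errors "$HOME/Library/Logs/Claude"
```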

> [accordion] Tool calls failing silently
>
> If Claude attempts to use the tools but they fail:
>
> 1. Check Claude's logs for errors
> 2. Verify your server builds and runs without errors
> 3. Try restarting Claude Desktop

> [accordion] None of this is working. What do I do?
>
> Refer to our [debugging guide](/docs/2026-07-28/tools/debugging) for additional debugging tools and more detailed guidance.

> [accordion] ENOENT error and `${APPDATA}` in paths on Windows
>
> If your configured server fails to load and its logs show an error with `${APPDATA}` in a path, you may need to add the expanded value of `%APPDATA%` to the server's `env` key in `claude_desktop_config.json`:
>
> ```json theme={null}
> {
>   "mcpServers": {
>     "filesystem": {
>       "command": "npx",
>       "args": [
>         "-y",
>         "@modelcontextprotocol/server-filesystem@2.4.1",
>         "C:\\Users\\username\\Desktop",
>         "C:\\Users\\username\\Downloads"
>       ],
>       "env": {
>         "APPDATA": "C:\\Users\\username\\AppData\\Roaming"
>       }
>     }
>   }
> }
> ```
>
> With this change in place, launch Claude Desktop once again.
>
> > [!WARNING]
> >
> > **npm should be installed globally**
> >
> > The `npx` command may continue to fail if npm is not installed globally. If it is, the `%APPDATA%\npm` directory exists on your system. If that directory is missing, install npm globally by running the following command:
> >
> > ```bash theme={null}
> > npm install -g npm
> > ```
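
Backslashes must be doubled inside JSON strings, which is easy to get wrong when copying a Windows path by hand. This sketch builds the `env` entry for you; the `appdata_env_line` helper is hypothetical and assumes a bash environment on Windows, such as Git Bash.

```bash theme={null}
# Hypothetical helper: prints a JSON "APPDATA" entry for Windows path $1
appdata_env_line() {
  # Double every backslash so the path is a valid JSON string
  escaped="$(printf '%s\n' "$1" | sed 's/\\/\\\\/g')"
  printf '"APPDATA": "%s"\n' "$escaped"
}

appdata_env_line 'C:\Users\username\AppData\Roaming'
# prints "APPDATA": "C:\\Users\\username\\AppData\\Roaming"
```

To use your real value, run `appdata_env_line "$APPDATA"` and paste the output inside the `env` object.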

## Next Steps

Now that you've successfully connected Claude Desktop to a local MCP server, explore these options to expand your setup:

> [card] [Explore other servers](https://registry.modelcontextprotocol.io/)
>
> Browse the servers published to the MCP Registry

> [card] [Build your own server](/docs/2026-07-28/develop/build-server)
>
> Create custom MCP servers tailored to your specific workflows and
> integrations

> [card] [Connect to remote servers](/docs/2026-07-28/develop/connect-remote-servers)
>
> Learn how to connect Claude to remote MCP servers for cloud-based tools and
> services

> [card] [Understand the protocol](/docs/2026-07-28/learn/architecture)
>
> Dive deeper into how MCP works and its architecture