# Connect to Remote MCP Servers
Source: https://modelcontextprotocol.io/docs/2026-07-28/develop/connect-remote-servers

Learn how to connect Claude to remote MCP servers and extend its capabilities with internet-hosted tools and data sources

Remote MCP servers extend AI applications beyond your local environment by providing access to internet-hosted tools, services, and data sources. With a remote server connected, an AI assistant can work through complex, multi-step projects using real-time data from external resources.

Many clients now support remote MCP servers. This guide uses [Claude](https://claude.ai/) and its Custom Connectors feature as the example, but the concepts apply broadly to other MCP-compatible clients.

## Understanding Remote MCP Servers

Remote MCP servers work like local MCP servers but are hosted on the internet rather than on your machine. They expose tools, prompts, and resources that Claude can use to perform tasks on your behalf. These servers can integrate with project management tools, documentation systems, code repositories, and any other service that offers an API.

The key advantage of remote MCP servers is their accessibility. Unlike local servers that require installation and configuration on each device, remote servers are available from any MCP client with an internet connection. This makes them ideal for web-based AI applications, integrations that emphasize ease of use, and services that require server-side processing or authentication.
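
To show why no per-device installation is needed, here is a minimal sketch of how a client might package requests for a remote server, assuming the server accepts JSON-RPC 2.0 messages over HTTP POST (MCP's Streamable HTTP transport). The `build_request` helper and the `mcp.example.com` URL are hypothetical. The sketch also omits credentials and any version headers or metadata that your protocol revision requires.

```python
import json
import urllib.request

# Hypothetical endpoint, used for illustration only.
SERVER_URL = "https://mcp.example.com/mcp"


def build_request(url: str, method: str, request_id: int) -> urllib.request.Request:
    """Hypothetical helper: wrap a JSON-RPC call in an HTTP POST without sending it."""
    body = {"jsonrpc": "2.0", "id": request_id, "method": method}
    return urllib.request.Request(
        url,
        data=json.dumps(body).encode("utf-8"),
        headers={
            "Content-Type": "application/json",
            # The server may reply with plain JSON or with an event stream.
            "Accept": "application/json, text/event-stream",
        },
        method="POST",
    )


# One request for each kind of capability a server can expose.
methods = ["tools/list", "prompts/list", "resources/list"]
pending = [build_request(SERVER_URL, m, i) for i, m in enumerate(methods, start=1)]

for request in pending:
    print(request.get_method(), request.full_url, request.data.decode("utf-8"))
```

The client needs only a URL and a network connection to address the server. In practice, Claude or an MCP SDK builds and sends these messages for you.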

## What Are Custom Connectors?

Custom Connectors are the bridge between Claude and remote MCP servers. They connect Claude directly to the tools and data sources your workflows depend on, so Claude can act inside that software and draw on the context it holds.

With Custom Connectors, you can:

* [Connect Claude to existing remote MCP servers](https://support.claude.com/en/articles/11175166-getting-started-with-custom-connectors-using-remote-mcp) provided by third-party developers
* [Build your own remote MCP servers to connect with any tool](/docs/2026-07-28/develop/build-server)

## Connecting to a Remote MCP Server

To connect Claude to a remote MCP server, add a Custom Connector through the [Claude interface](https://claude.ai/). This establishes a secure connection between Claude and your chosen remote server.

**1. Navigate to Connector Settings**

Open Claude Desktop or Claude in your browser, then navigate to the settings page:

* **Desktop**: Either use the keyboard shortcut `Ctrl+Comma` or click the top-left menu icon ![](https://mintcdn.com/mcp/cpXzQjUOzyH0mCNH/images/claude-desktop-hamburger-menu-icon.png?fit=max\&auto=format\&n=cpXzQjUOzyH0mCNH\&q=85\&s=66e498f668362c79f829a07b5ce863c8), hover over "File", and select "Settings"
* **Browser**: Either use the keyboard shortcut `⌘⇧,` (*macOS*) or click your profile icon and select "Settings" from the menu

Once you're on the settings page, click "Connectors" in the sidebar. This displays your currently configured connectors and provides options for adding new ones.

**2. Add a Custom Connector**

In the Connectors section, click the "Add" button at the top right of the window, then select "Add custom connector" from the dropdown. To follow along, copy the example server URL below:

```text Example Remote Server
https://example-server.modelcontextprotocol.io/mcp
```

![Add custom connector button in Claude settings](https://mintcdn.com/mcp/4ZXF1PrDkEaJvXpn/images/quickstart-remote/1-add-connector.png?fit=max\&auto=format\&n=4ZXF1PrDkEaJvXpn\&q=85\&s=b5ae9b23164875bbaa3aff4c178cdc64)

A dialog prompts you for the remote MCP server URL, which the server's developer or administrator should provide. Enter the complete URL, including the protocol (`https://`) and any required path components.

![Dialog for entering remote MCP server URL](https://mintcdn.com/mcp/4ZXF1PrDkEaJvXpn/images/quickstart-remote/2-connect.png?fit=max\&auto=format\&n=4ZXF1PrDkEaJvXpn\&q=85\&s=0934f16d8e016cade8e560c8f89d011b)

After entering the URL, click "Add" to proceed with the connection.
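
What counts as a complete URL can be sketched as a quick check. The `check_server_url` helper is hypothetical and is not the validation Claude performs. It assumes that a missing path is worth a second look, although some servers may be hosted at the root.

```python
from urllib.parse import urlsplit


def check_server_url(url: str) -> list[str]:
    """Hypothetical helper: return a list of likely problems with a server URL."""
    parts = urlsplit(url.strip())
    problems = []
    if parts.scheme != "https":
        problems.append("URL should start with https://")
    if not parts.hostname:
        problems.append("URL has no host name")
    # Assumption: most endpoints include a path such as /mcp, so flag a bare host.
    if parts.path in ("", "/"):
        problems.append("URL has no path; confirm the endpoint with the developer")
    return problems


for candidate in [
    "https://example-server.modelcontextprotocol.io/mcp",
    "https://example-server.modelcontextprotocol.io",
    "http://example-server.modelcontextprotocol.io/mcp",
]:
    print(candidate, check_server_url(candidate) or "looks complete")
```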

**3. Complete Authentication**

Most remote MCP servers require authentication to ensure secure access to their resources. The authentication process varies depending on the server implementation but commonly involves OAuth, API keys, or username/password combinations.

![Authentication screen for remote MCP server](https://mintcdn.com/mcp/4ZXF1PrDkEaJvXpn/images/quickstart-remote/3-auth.png?fit=max\&auto=format\&n=4ZXF1PrDkEaJvXpn\&q=85\&s=89af6e1b85718637231388697cc7b015)

Follow the authentication prompts provided by the server. This may redirect you to a third-party authentication provider or display a form within Claude. Once authentication is complete, Claude will establish a secure connection to the remote server.
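
For the OAuth case, the redirect can be illustrated with a minimal sketch, assuming the authorization code flow with PKCE (RFC 7636). The endpoint, client ID, redirect URI, and helper names are hypothetical, and a real server may require extra parameters such as scopes. Claude handles this exchange for you, so the sketch only shows what the redirect might carry.

```python
import base64
import hashlib
import secrets
from urllib.parse import urlencode

# Hypothetical values, used for illustration only.
AUTHORIZE_ENDPOINT = "https://auth.example.com/authorize"
CLIENT_ID = "example-client"
REDIRECT_URI = "https://client.example.com/callback"


def pkce_challenge(verifier: str) -> str:
    """S256 method: unpadded base64url encoding of the verifier's SHA-256 hash."""
    digest = hashlib.sha256(verifier.encode("ascii")).digest()
    return base64.urlsafe_b64encode(digest).rstrip(b"=").decode("ascii")


def authorization_url(verifier: str, state: str) -> str:
    """Hypothetical helper: build the URL the user is sent to in order to sign in."""
    query = urlencode({
        "response_type": "code",
        "client_id": CLIENT_ID,
        "redirect_uri": REDIRECT_URI,
        "state": state,
        "code_challenge": pkce_challenge(verifier),
        "code_challenge_method": "S256",
    })
    return f"{AUTHORIZE_ENDPOINT}?{query}"


# The verifier stays with the client; only its hash appears in the URL.
verifier = secrets.token_urlsafe(32)
state = secrets.token_urlsafe(16)
print(authorization_url(verifier, state))
```

The client presents the verifier later, when it exchanges the authorization code for a token, so an intercepted code is not usable on its own.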

**4. Access Resources and Prompts**

Once the connection succeeds, the remote server’s resources and prompts become available in your Claude conversations. To access them, click the "Add files, connectors, and more /" indicator ![](https://mintcdn.com/mcp/cpXzQjUOzyH0mCNH/images/claude-add-files-connectors-and-more.png?fit=max\&auto=format\&n=cpXzQjUOzyH0mCNH\&q=85\&s=53acf21f6807dd5323b70b84b5d98d8a) in the bottom-left corner of the message input area. Then hover over "Connectors" and move the cursor over "Add to Example Remote Server" to display the attachment menu.

![Attachment menu showing available resources](https://mintcdn.com/mcp/cpXzQjUOzyH0mCNH/images/quickstart-remote/4-select-resources-menu.png?fit=max\&auto=format\&n=cpXzQjUOzyH0mCNH\&q=85\&s=e5fa85174f8acbadbd709bac66f42d5c)

The menu displays all available resources and prompts from your connected server. Select the items you want to include in your conversation. These resources provide Claude with context and information from your external tools.

![Selecting specific resources and prompts from the menu](https://mintcdn.com/mcp/cpXzQjUOzyH0mCNH/images/quickstart-remote/5-select-prompts-resources.png?fit=max\&auto=format\&n=cpXzQjUOzyH0mCNH\&q=85\&s=68722669d9e18252756885c703e4f221)
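
A menu like this could be assembled from what the server advertises. The sketch below assumes the client already holds the results of `resources/list` and `prompts/list` calls. The sample entries and the `build_menu` helper are hypothetical and do not reflect the example server's actual contents or Claude's implementation.

```python
# Hypothetical results, trimmed to a few fields.
resources_result = {
    "resources": [
        {"uri": "file:///docs/roadmap.md", "name": "roadmap"},
        {"uri": "file:///docs/faq.md", "name": "faq"},
    ]
}
prompts_result = {"prompts": [{"name": "summarize", "description": "Summarize a document"}]}


def build_menu(resources: dict, prompts: dict) -> list[tuple[str, str]]:
    """Hypothetical helper: merge both results into (kind, name) menu entries."""
    entries = [("resource", item["name"]) for item in resources.get("resources", [])]
    entries += [("prompt", item["name"]) for item in prompts.get("prompts", [])]
    return entries


menu = build_menu(resources_result, prompts_result)
for kind, name in menu:
    print(f"{kind}: {name}")
```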

**5. Configure Tool Permissions**

Remote MCP servers often expose multiple tools with varying capabilities. You can control which tools Claude is allowed to use by configuring permissions in the connector settings. This ensures Claude only performs actions you've explicitly authorized.

![Tool permission configuration interface](https://mintcdn.com/mcp/cpXzQjUOzyH0mCNH/images/quickstart-remote/6-configure-tools.png?fit=max\&auto=format\&n=cpXzQjUOzyH0mCNH\&q=85\&s=5cfd8b2c5d06e7e3699eac24c68d090e)

Navigate back to the Connectors settings and click on your connected server. Here you can enable or disable specific tools, set usage limits, and configure other security parameters according to your needs.
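
The effect of enabling and disabling tools can be sketched as a filter. The tool names, the `permissions` mapping, and the `usable_tools` helper are hypothetical. They model the idea that only explicitly authorized tools are used and are not Claude's actual settings format.

```python
# Hypothetical tools advertised by a server.
server_tools = ["search_issues", "create_issue", "delete_project"]

# Hypothetical per-tool settings: True means enabled, False means disabled.
permissions = {"search_issues": True, "create_issue": False, "delete_project": False}


def usable_tools(tools: list[str], allowed: dict[str, bool]) -> list[str]:
    """Hypothetical helper: keep only the tools that are explicitly enabled."""
    return [tool for tool in tools if allowed[tool]]


print(usable_tools(server_tools, permissions))
```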

## Best Practices for Using Remote MCP Servers

When working with remote MCP servers, consider these recommendations to ensure a secure and efficient experience:

**Security considerations**: Always verify the authenticity of remote MCP servers before connecting. Only connect to servers from trusted sources, and review the permissions requested during authentication. Be cautious about granting access to sensitive data or systems.

**Managing multiple connectors**: You can connect to multiple remote MCP servers simultaneously. Organize your connectors by purpose or project to maintain clarity. Regularly review and remove connectors you no longer use to keep your workspace organized and secure.
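
Both recommendations can be combined into a periodic review. This is a minimal sketch, assuming you keep your own record of connectors and when you last used them. The `Connector` type, the trusted host list, the sample entries, and the 90-day threshold are all hypothetical.

```python
from dataclasses import dataclass
from datetime import date, timedelta
from urllib.parse import urlsplit

# Hypothetical policy: hosts you have verified and an arbitrary idle limit.
TRUSTED_HOSTS = {"example-server.modelcontextprotocol.io"}
MAX_IDLE = timedelta(days=90)


@dataclass
class Connector:
    """Hypothetical record of a configured connector."""
    name: str
    url: str
    last_used: date


def review(connector: Connector, today: date) -> list[str]:
    """Return the reasons, if any, to reconsider keeping this connector."""
    reasons = []
    # Compare the exact host name so look-alike domains do not pass.
    if urlsplit(connector.url).hostname not in TRUSTED_HOSTS:
        reasons.append("unverified host")
    if today - connector.last_used > MAX_IDLE:
        reasons.append("unused")
    return reasons


connectors = [
    Connector("example", "https://example-server.modelcontextprotocol.io/mcp", date(2026, 1, 10)),
    Connector("old-trial", "https://mcp.example.com/mcp", date(2025, 6, 1)),
]
for connector in connectors:
    print(connector.name, review(connector, date(2026, 2, 1)) or "keep")
```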

## Next Steps

Now that you've connected Claude to a remote MCP server, try its tools in your conversations to automate tasks, access external data, or integrate with your existing workflows.

> [Build your own remote server](/docs/2026-07-28/develop/build-server)
>
> Create custom remote MCP servers to integrate with proprietary tools and services

> [Explore available servers](https://registry.modelcontextprotocol.io/)
>
> Browse the servers published to the MCP Registry

> [Connect local servers](/docs/2026-07-28/develop/connect-local-servers)
>
> Learn how to connect Claude Desktop to local MCP servers for direct system access

> [Understand the architecture](/docs/2026-07-28/learn/architecture)
>
> Dive deeper into MCP's architecture and how it works

Remote MCP servers extend what Claude can do. As you become familiar with these integrations, you'll find new ways to streamline your workflows and complete complex tasks more efficiently.